---
# generated by https://github.com/hashicorp/terraform-plugin-docs
page_title: "anthropic_beta_agent Resource - Anthropic"
subcategory: ""
description: |-
  A Managed Agents agent.
---

# anthropic_beta_agent (Resource)

A Managed Agents `agent`.

## Example Usage

```terraform
resource "anthropic_beta_agent" "example_beta_agent" {
  model = {
    id     = "claude-opus-5-5"
    effort = { high = {} }
    speed  = "standard"
  }
  name        = "My First Agent"
  description = "A general-purpose starter agent."
  metadata    = { foo = "bar" }
  multiagent  = { multiagent_20261001 = { workflows = { enabled = {} } } }
  system      = "You are a general-purpose agent that can research, write code, run commands, and use connected tools to complete the user's task end to end."
  tools       = [{ agent_toolset_20260401 = {} }]
}
```

<!-- schema generated by tfplugindocs -->
## Schema

### Required

- `model` (Attributes) Model identifier. Accepts the [model string](https://platform.claude.com/docs/en/about-claude/models/overview#latest-models-comparison), e.g. `claude-opus-5-5`, or a `model_config` object for additional configuration control (see [below for nested schema](#nestedatt--model))
- `name` (String) Human-readable name for the agent.

### Optional

- `betas` (List of String) Values to send in the `anthropic-beta` header, in addition to `managed-agents-2026-04-01` (always sent) and the provider's `betas`. Changing only this list updates the resource in place. If the API stops accepting a value, correct the list and run `terraform apply -refresh=false`.
- `deletion_protection` (Boolean) Whether Terraform refuses to destroy or replace the agent. Destroying or replacing the agent archives it. Defaults to `true`. To destroy or replace the agent, set this to `false` and apply that change first.
- `description` (String) Description of what the agent does.
- `execution_identity` (Attributes) Execution principal for runs of this agent. Omitting it, setting it to `null`, or selecting `service_account` (`{"type": "service_account"}` in the API) stores the default. (see [below for nested schema](#nestedatt--execution_identity))
- `mcp_servers` (Attributes List) MCP servers this agent connects to. Maximum 20. Names must be unique within the array. Every server must be referenced by an `mcp_toolset` in `tools`; unreferenced servers are rejected. See the [MCP connector guide](https://platform.claude.com/docs/en/managed-agents/mcp-connector). (see [below for nested schema](#nestedatt--mcp_servers))
- `metadata` (Map of String) Arbitrary key-value metadata. Maximum 16 pairs, keys up to 64 chars, values up to 512 chars.
- `multiagent` (Attributes) Multiagent orchestration configuration. (see [below for nested schema](#nestedatt--multiagent))
- `skills` (Attributes List) Skills available to the agent. (see [below for nested schema](#nestedatt--skills))
- `system` (String) System prompt for the agent.
- `tools` (Attributes List) Tool configurations available to the agent. Maximum of 256 tools across all toolsets allowed. (see [below for nested schema](#nestedatt--tools))
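
Because `deletion_protection` defaults to `true`, removing an agent takes two steps. The following is a minimal sketch of the first step; the resource label and agent name are placeholders.

```terraform
# Placeholder label and name.
resource "anthropic_beta_agent" "scratch" {
  name  = "Scratch Agent"
  model = { id = "claude-opus-5-5" }

  # Apply this change on its own before destroying or replacing the agent.
  deletion_protection = false
}
```

Run `terraform apply` to store the new value, then destroy or replace the resource in a later run, which archives the agent.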

### Read-Only

- `archived_at` (String) When the agent was archived. Null if not archived.
- `created_at` (String) When the agent was created, as an RFC 3339 timestamp.
- `id` (String) The ID of this resource.
- `updated_at` (String) When the agent was last updated, as an RFC 3339 timestamp.
- `version` (Number) The agent's current version. Starts at 1 and increments when the agent is modified.
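
Read-only attributes can be exported for use outside the module. A minimal sketch, with placeholder resource and output names:

```terraform
# Placeholder label and name.
resource "anthropic_beta_agent" "exported" {
  name  = "Exported Agent"
  model = { id = "claude-opus-5-5" }
}

# The agent's ID.
output "agent_id" {
  value = anthropic_beta_agent.exported.id
}

# Starts at 1 and increments when the agent is modified.
output "agent_version" {
  value = anthropic_beta_agent.exported.version
}
```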

<a id="nestedatt--model"></a>
### Nested Schema for `model`

Required:

- `id` (String) The model that will power your agent. See [models](https://docs.anthropic.com/en/docs/models-overview) for additional details and options.

Optional:

- `effort` (Attributes) How hard Claude works on each inference call. On create, omitting it resolves the per-model default; on update, omitting it leaves the stored value unchanged, unless the model `id` changes. (see [below for nested schema](#nestedatt--model--effort))
- `inference_geo` (String) Geographic region for model inference. When unset, requests fall back to the workspace's `default_inference_geo`. On update, `model` is replaced as a whole object, so omitting `inference_geo` clears it.
- `speed` (String) Inference speed mode. `fast` provides significantly faster output token generation at premium pricing. Defaults to `standard`. Not all models support `fast`; invalid combinations are rejected at create time. Removing it from the configuration keeps the current value until the model `id` changes. Available values: `standard`, `fast`.
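
The optional `model` attributes behave differently when removed, so it can help to see them together. A minimal sketch, assuming the region is supplied through a hypothetical `inference_geo` variable, since valid region values are not listed here:

```terraform
# Hypothetical variable: supply a region your workspace accepts.
variable "inference_geo" {
  type = string
}

resource "anthropic_beta_agent" "tuned" {
  name = "Tuned Agent"
  model = {
    id = "claude-opus-5-5"

    # Removing this keeps the stored value unless `id` changes.
    effort = { medium = {} }

    # Removing this clears it, so requests use the workspace default.
    inference_geo = var.inference_geo

    # Removing this keeps the current value until `id` changes.
    speed = "standard"
  }
}
```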

<a id="nestedatt--model--effort"></a>
### Nested Schema for `model.effort`

Optional:

- `high` (Attributes) (see [below for nested schema](#nestedatt--model--effort--high))
- `low` (Attributes) (see [below for nested schema](#nestedatt--model--effort--low))
- `max` (Attributes) (see [below for nested schema](#nestedatt--model--effort--max))
- `medium` (Attributes) (see [below for nested schema](#nestedatt--model--effort--medium))
- `xhigh` (Attributes) (see [below for nested schema](#nestedatt--model--effort--xhigh))

<a id="nestedatt--model--effort--high"></a>
### Nested Schema for `model.effort.high`


<a id="nestedatt--model--effort--low"></a>
### Nested Schema for `model.effort.low`


<a id="nestedatt--model--effort--max"></a>
### Nested Schema for `model.effort.max`


<a id="nestedatt--model--effort--medium"></a>
### Nested Schema for `model.effort.medium`


<a id="nestedatt--model--effort--xhigh"></a>
### Nested Schema for `model.effort.xhigh`




<a id="nestedatt--execution_identity"></a>
### Nested Schema for `execution_identity`

Optional:

- `aws_role` (Attributes) (see [below for nested schema](#nestedatt--execution_identity--aws_role))
- `service_account` (Attributes) (see [below for nested schema](#nestedatt--execution_identity--service_account))

<a id="nestedatt--execution_identity--aws_role"></a>
### Nested Schema for `execution_identity.aws_role`

Optional:

- `role_arn` (String) The IAM role's ARN, e.g. "arn:aws:iam::123456789012:role/my-agent-runner". Maximum 2048 characters.
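
To run the agent as an IAM role instead of the default service account, select the `aws_role` variant. A minimal sketch that reuses the sample ARN above as a placeholder; the resource label and name are also placeholders.

```terraform
resource "anthropic_beta_agent" "aws_runner" {
  name  = "AWS Runner"
  model = { id = "claude-opus-5-5" }

  execution_identity = {
    aws_role = {
      # Placeholder ARN: replace with your own role.
      role_arn = "arn:aws:iam::123456789012:role/my-agent-runner"
    }
  }
}
```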


<a id="nestedatt--execution_identity--service_account"></a>
### Nested Schema for `execution_identity.service_account`



<a id="nestedatt--mcp_servers"></a>
### Nested Schema for `mcp_servers`

Required:

- `url` (Attributes) (see [below for nested schema](#nestedatt--mcp_servers--url))

<a id="nestedatt--mcp_servers--url"></a>
### Nested Schema for `mcp_servers.url`

Optional:

- `name` (String) Unique name for this server, referenced by `mcp_toolset` configurations. 1-255 characters.
- `url` (String, Sensitive) Endpoint URL for the MCP server.
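
Each server must be paired with an `mcp_toolset` entry in `tools`, or it is rejected. The sketch below shows that pairing. The toolset refers to the server through its `mcp_server_name` attribute. The variable and the server name `docs` are placeholders.

```terraform
# Hypothetical variable, marked sensitive to match the `url` attribute.
variable "docs_mcp_url" {
  type      = string
  sensitive = true
}

resource "anthropic_beta_agent" "with_mcp" {
  name  = "Docs Agent"
  model = { id = "claude-opus-5-5" }

  mcp_servers = [{
    # The outer `url` selects the server type; the inner `url` is the endpoint.
    url = {
      name = "docs"
      url  = var.docs_mcp_url
    }
  }]

  tools = [{
    # The value must match the server name above.
    mcp_toolset = { mcp_server_name = "docs" }
  }]
}
```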



<a id="nestedatt--multiagent"></a>
### Nested Schema for `multiagent`

Optional:

- `coordinator` (Attributes) (see [below for nested schema](#nestedatt--multiagent--coordinator))
- `multiagent_20261001` (Attributes) (see [below for nested schema](#nestedatt--multiagent--multiagent_20261001))

<a id="nestedatt--multiagent--coordinator"></a>
### Nested Schema for `multiagent.coordinator`

Optional:

- `agents` (Attributes List) Agents the coordinator may spawn as session threads. 1–20 entries. In the API, each entry is an agent ID string, a versioned `{"type":"agent","id","version"}` reference, or `{"type":"self"}` to allow recursive self-invocation; in Terraform, write these using the entry's `agent` or `self` attribute. Entries must reference distinct agents (after resolving `self` and string forms), with at most one `self`. Referenced agents must exist, must not be archived, and must not themselves have `multiagent` set (depth limit 1). (see [below for nested schema](#nestedatt--multiagent--coordinator--agents))

<a id="nestedatt--multiagent--coordinator--agents"></a>
### Nested Schema for `multiagent.coordinator.agents`

Optional:

- `advisor` (Attributes) (see [below for nested schema](#nestedatt--multiagent--coordinator--agents--advisor))
- `agent` (Attributes) (see [below for nested schema](#nestedatt--multiagent--coordinator--agents--agent))
- `self` (Attributes) A reference to this agent itself, allowing recursive self-invocation. If this entry is replaced with another agent outside Terraform, the plan does not show the change. (see [below for nested schema](#nestedatt--multiagent--coordinator--agents--self))
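
A coordinator roster can mix these entry types. A minimal sketch with one worker agent and one `self` entry, assuming each list element sets a single variant; labels and names are placeholders.

```terraform
# The worker has no `multiagent` block, which respects the depth limit of 1.
resource "anthropic_beta_agent" "worker" {
  name  = "Worker"
  model = { id = "claude-opus-5-5" }
}

resource "anthropic_beta_agent" "coordinator" {
  name  = "Coordinator"
  model = { id = "claude-opus-5-5" }

  multiagent = {
    coordinator = {
      # Assumption: one variant per list element.
      agents = [
        { agent = { id = anthropic_beta_agent.worker.id } },
        # At most one `self` entry is allowed.
        { self = {} },
      ]
    }
  }
}
```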

<a id="nestedatt--multiagent--coordinator--agents--advisor"></a>
### Nested Schema for `multiagent.coordinator.agents.advisor`

Optional:

- `model` (String) A Claude model ID. The model must be permitted as an advisor for this agent's model.


<a id="nestedatt--multiagent--coordinator--agents--agent"></a>
### Nested Schema for `multiagent.coordinator.agents.agent`

Optional:

- `id` (String) The `agent` ID.
- `version` (Number) The specific `agent` version to use. If you omit it, the reference stays at the version that was latest when you added the agent; removing it later keeps the current version. An omitted version moves to the latest when `id` or the entry's position in the list changes. To follow new versions, set it to the referenced agent's `version` attribute. Must be at least 1 if specified.
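
Omitting `version` does not track new releases, so following them needs an explicit reference. A minimal sketch contrasting a fixed pin with a tracking reference; labels and names are placeholders.

```terraform
resource "anthropic_beta_agent" "stable" {
  name  = "Stable Worker"
  model = { id = "claude-opus-5-5" }
}

resource "anthropic_beta_agent" "evolving" {
  name  = "Evolving Worker"
  model = { id = "claude-opus-5-5" }
}

resource "anthropic_beta_agent" "lead" {
  name  = "Lead"
  model = { id = "claude-opus-5-5" }

  multiagent = {
    coordinator = {
      agents = [
        {
          # Pinned: stays on version 1 even if the worker changes.
          agent = {
            id      = anthropic_beta_agent.stable.id
            version = 1
          }
        },
        {
          # Tracking: uses the worker's current version.
          agent = {
            id      = anthropic_beta_agent.evolving.id
            version = anthropic_beta_agent.evolving.version
          }
        },
      ]
    }
  }
}
```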


<a id="nestedatt--multiagent--coordinator--agents--self"></a>
### Nested Schema for `multiagent.coordinator.agents.self`




<a id="nestedatt--multiagent--multiagent_20261001"></a>
### Nested Schema for `multiagent.multiagent_20261001`

Optional:

- `advisor` (Attributes) Whether the session's primary thread can consult an advisor model. Defaults to disabled. Removing it from the configuration keeps the current value. (see [below for nested schema](#nestedatt--multiagent--multiagent_20261001--advisor))
- `subagents` (Attributes) Whether the agent can spawn session threads. Defaults to enabled. Removing it from the configuration keeps the current value. (see [below for nested schema](#nestedatt--multiagent--multiagent_20261001--subagents))
- `workflows` (Attributes) Whether the agent can start workflow runs. Defaults to enabled. Removing it from the configuration keeps the current value. (see [below for nested schema](#nestedatt--multiagent--multiagent_20261001--workflows))
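
Each setting is switched by choosing its `enabled` or `disabled` variant. A minimal sketch that inverts all three defaults, assuming the advisor model comes from a hypothetical `advisor_model` variable:

```terraform
# Hypothetical variable: must name a model permitted as an advisor
# for this agent's model.
variable "advisor_model" {
  type = string
}

resource "anthropic_beta_agent" "advised" {
  name  = "Advised Agent"
  model = { id = "claude-opus-5-5" }

  multiagent = {
    multiagent_20261001 = {
      advisor   = { enabled = { model = var.advisor_model } }
      subagents = { disabled = {} }
      workflows = { disabled = {} }
    }
  }
}
```

Since removing a setting keeps its current value, switching the advisor back off means writing `advisor = { disabled = {} }` rather than deleting the line.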

<a id="nestedatt--multiagent--multiagent_20261001--advisor"></a>
### Nested Schema for `multiagent.multiagent_20261001.advisor`

Optional:

- `disabled` (Attributes) (see [below for nested schema](#nestedatt--multiagent--multiagent_20261001--advisor--disabled))
- `enabled` (Attributes) (see [below for nested schema](#nestedatt--multiagent--multiagent_20261001--advisor--enabled))

<a id="nestedatt--multiagent--multiagent_20261001--advisor--disabled"></a>
### Nested Schema for `multiagent.multiagent_20261001.advisor.disabled`


<a id="nestedatt--multiagent--multiagent_20261001--advisor--enabled"></a>
### Nested Schema for `multiagent.multiagent_20261001.advisor.enabled`

Optional:

- `model` (String) A Claude model ID. The model must be permitted as an advisor for this agent's model.



<a id="nestedatt--multiagent--multiagent_20261001--subagents"></a>
### Nested Schema for `multiagent.multiagent_20261001.subagents`

Optional:

- `disabled` (Attributes) (see [below for nested schema](#nestedatt--multiagent--multiagent_20261001--subagents--disabled))
- `enabled` (Attributes) (see [below for nested schema](#nestedatt--multiagent--multiagent_20261001--subagents--enabled))

<a id="nestedatt--multiagent--multiagent_20261001--subagents--disabled"></a>
### Nested Schema for `multiagent.multiagent_20261001.subagents.disabled`


<a id="nestedatt--multiagent--multiagent_20261001--subagents--enabled"></a>
### Nested Schema for `multiagent.multiagent_20261001.subagents.enabled`

Optional:

- `inline_agents` (Attributes) Whether the agent can define inline agents when it spawns session threads. Defaults to enabled.
Removing it from the configuration keeps the current value. (see [below for nested schema](#nestedatt--multiagent--multiagent_20261001--subagents--enabled--inline_agents))
- `predefined_agents` (Attributes List) Predefined agents that this agent can spawn as session threads. At most 20. Defaults to null. Null and an empty list both mean no predefined agents. This list is separate from `workflows.predefined_agents`, and an agent in one list is not added to the other. (see [below for nested schema](#nestedatt--multiagent--multiagent_20261001--subagents--enabled--predefined_agents))
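
Combining these two attributes is one way to limit which agents can be spawned. A minimal sketch that disables inline agents and lists a single predefined one; labels and names are placeholders.

```terraform
resource "anthropic_beta_agent" "researcher" {
  name  = "Researcher"
  model = { id = "claude-opus-5-5" }
}

resource "anthropic_beta_agent" "planner" {
  name  = "Planner"
  model = { id = "claude-opus-5-5" }

  multiagent = {
    multiagent_20261001 = {
      subagents = {
        enabled = {
          # The planner cannot define new agents when spawning threads.
          inline_agents = { disabled = {} }

          # Applies to session threads only, not to workflow runs.
          predefined_agents = [
            { agent = { id = anthropic_beta_agent.researcher.id } },
          ]
        }
      }
    }
  }
}
```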

<a id="nestedatt--multiagent--multiagent_20261001--subagents--enabled--inline_agents"></a>
### Nested Schema for `multiagent.multiagent_20261001.subagents.enabled.inline_agents`

Optional:

- `disabled` (Attributes) (see [below for nested schema](#nestedatt--multiagent--multiagent_20261001--subagents--enabled--inline_agents--disabled))
- `enabled` (Attributes) (see [below for nested schema](#nestedatt--multiagent--multiagent_20261001--subagents--enabled--inline_agents--enabled))

<a id="nestedatt--multiagent--multiagent_20261001--subagents--enabled--inline_agents--disabled"></a>
### Nested Schema for `multiagent.multiagent_20261001.subagents.enabled.inline_agents.disabled`


<a id="nestedatt--multiagent--multiagent_20261001--subagents--enabled--inline_agents--enabled"></a>
### Nested Schema for `multiagent.multiagent_20261001.subagents.enabled.inline_agents.enabled`



<a id="nestedatt--multiagent--multiagent_20261001--subagents--enabled--predefined_agents"></a>
### Nested Schema for `multiagent.multiagent_20261001.subagents.enabled.predefined_agents`

Optional:

- `agent` (Attributes) (see [below for nested schema](#nestedatt--multiagent--multiagent_20261001--subagents--enabled--predefined_agents--agent))
- `self` (Attributes) A reference to this agent itself. If this entry is replaced with another agent outside Terraform, the plan does not show the change. (see [below for nested schema](#nestedatt--multiagent--multiagent_20261001--subagents--enabled--predefined_agents--self))

<a id="nestedatt--multiagent--multiagent_20261001--subagents--enabled--predefined_agents--agent"></a>
### Nested Schema for `multiagent.multiagent_20261001.subagents.enabled.predefined_agents.agent`

Optional:

- `id` (String) The `agent` ID.
- `version` (Number) The specific `agent` version to use. If you omit it, the reference stays at the version that was latest when you added the agent; removing it later keeps the current version. An omitted version moves to the latest when `id` or the entry's position in the list changes. To follow new versions, set it to the referenced agent's `version` attribute. Must be at least 1 if specified.


<a id="nestedatt--multiagent--multiagent_20261001--subagents--enabled--predefined_agents--self"></a>
### Nested Schema for `multiagent.multiagent_20261001.subagents.enabled.predefined_agents.self`





<a id="nestedatt--multiagent--multiagent_20261001--workflows"></a>
### Nested Schema for `multiagent.multiagent_20261001.workflows`

Optional:

- `disabled` (Attributes) (see [below for nested schema](#nestedatt--multiagent--multiagent_20261001--workflows--disabled))
- `enabled` (Attributes) (see [below for nested schema](#nestedatt--multiagent--multiagent_20261001--workflows--enabled))

<a id="nestedatt--multiagent--multiagent_20261001--workflows--disabled"></a>
### Nested Schema for `multiagent.multiagent_20261001.workflows.disabled`


<a id="nestedatt--multiagent--multiagent_20261001--workflows--enabled"></a>
### Nested Schema for `multiagent.multiagent_20261001.workflows.enabled`

Optional:

- `inline_agents` (Attributes) Whether a run's plan can define inline agents. Defaults to enabled.
Removing it from the configuration keeps the current value. (see [below for nested schema](#nestedatt--multiagent--multiagent_20261001--workflows--enabled--inline_agents))
- `predefined_agents` (Attributes List) Predefined agents that a run's plan can use. At most 20. Defaults to null. Null and an empty list both mean no predefined agents. This list is separate from `subagents.predefined_agents`, and an agent in one list is not added to the other. (see [below for nested schema](#nestedatt--multiagent--multiagent_20261001--workflows--enabled--predefined_agents))
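
Because the two lists are independent, an agent needed for both session threads and workflow runs has to appear in each. A minimal sketch that shares one list through a hypothetical local value; labels and names are placeholders.

```terraform
resource "anthropic_beta_agent" "helper" {
  name  = "Helper"
  model = { id = "claude-opus-5-5" }
}

locals {
  # Hypothetical local that keeps both lists identical.
  shared_agents = [
    { agent = { id = anthropic_beta_agent.helper.id } },
  ]
}

resource "anthropic_beta_agent" "orchestrator" {
  name  = "Orchestrator"
  model = { id = "claude-opus-5-5" }

  multiagent = {
    multiagent_20261001 = {
      subagents = { enabled = { predefined_agents = local.shared_agents } }
      workflows = { enabled = { predefined_agents = local.shared_agents } }
    }
  }
}
```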

<a id="nestedatt--multiagent--multiagent_20261001--workflows--enabled--inline_agents"></a>
### Nested Schema for `multiagent.multiagent_20261001.workflows.enabled.inline_agents`

Optional:

- `disabled` (Attributes) (see [below for nested schema](#nestedatt--multiagent--multiagent_20261001--workflows--enabled--inline_agents--disabled))
- `enabled` (Attributes) (see [below for nested schema](#nestedatt--multiagent--multiagent_20261001--workflows--enabled--inline_agents--enabled))

<a id="nestedatt--multiagent--multiagent_20261001--workflows--enabled--inline_agents--disabled"></a>
### Nested Schema for `multiagent.multiagent_20261001.workflows.enabled.inline_agents.disabled`


<a id="nestedatt--multiagent--multiagent_20261001--workflows--enabled--inline_agents--enabled"></a>
### Nested Schema for `multiagent.multiagent_20261001.workflows.enabled.inline_agents.enabled`



<a id="nestedatt--multiagent--multiagent_20261001--workflows--enabled--predefined_agents"></a>
### Nested Schema for `multiagent.multiagent_20261001.workflows.enabled.predefined_agents`

Optional:

- `agent` (Attributes) (see [below for nested schema](#nestedatt--multiagent--multiagent_20261001--workflows--enabled--predefined_agents--agent))
- `self` (Attributes) A reference to this agent itself. If this entry is replaced with another agent outside Terraform, the plan does not show the change. (see [below for nested schema](#nestedatt--multiagent--multiagent_20261001--workflows--enabled--predefined_agents--self))

<a id="nestedatt--multiagent--multiagent_20261001--workflows--enabled--predefined_agents--agent"></a>
### Nested Schema for `multiagent.multiagent_20261001.workflows.enabled.predefined_agents.agent`

Optional:

- `id` (String) The `agent` ID.
- `version` (Number) The specific `agent` version to use. If you omit it, the reference stays at the version that was latest when you added the agent; removing it later keeps the current version. An omitted version moves to the latest when `id` or the entry's position in the list changes. To follow new versions, set it to the referenced agent's `version` attribute. Must be at least 1 if specified.


<a id="nestedatt--multiagent--multiagent_20261001--workflows--enabled--predefined_agents--self"></a>
### Nested Schema for `multiagent.multiagent_20261001.workflows.enabled.predefined_agents.self`







<a id="nestedatt--skills"></a>
### Nested Schema for `skills`

Optional:

- `anthropic` (Attributes) (see [below for nested schema](#nestedatt--skills--anthropic))
- `custom` (Attributes) (see [below for nested schema](#nestedatt--skills--custom))

<a id="nestedatt--skills--anthropic"></a>
### Nested Schema for `skills.anthropic`

Optional:

- `skill_id` (String) Identifier of the Anthropic skill (e.g., "xlsx").
- `version` (String) Version to pin. Defaults to the latest version if omitted. Removing it from the configuration keeps the current value, but editing or moving the list entry can reset it.


<a id="nestedatt--skills--custom"></a>
### Nested Schema for `skills.custom`

Optional:

- `skill_id` (String) Tagged ID of the custom skill (e.g., "skill_01XJ5...").
- `version` (String) Version to pin. Defaults to the latest version if omitted. Removing it from the configuration keeps the current value, but editing or moving the list entry can reset it.
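
Anthropic and custom skills share the same `skills` list. A minimal sketch with one of each, assuming the custom skill's ID and version come from hypothetical variables:

```terraform
# Hypothetical variables: supply values for your own custom skill.
variable "custom_skill_id" {
  type = string
}

variable "custom_skill_version" {
  type = string
}

resource "anthropic_beta_agent" "skilled" {
  name  = "Skilled Agent"
  model = { id = "claude-opus-5-5" }

  skills = [
    # No version: defaults to the latest.
    { anthropic = { skill_id = "xlsx" } },
    {
      # Explicit version: keeps the pin in the configuration.
      custom = {
        skill_id = var.custom_skill_id
        version  = var.custom_skill_version
      }
    },
  ]
}
```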



<a id="nestedatt--tools"></a>
### Nested Schema for `tools`

Optional:

- `agent_toolset_20260401` (Attributes) (see [below for nested schema](#nestedatt--tools--agent_toolset_20260401))
- `custom` (Attributes) (see [below for nested schema](#nestedatt--tools--custom))
- `mcp_toolset` (Attributes) (see [below for nested schema](#nestedatt--tools--mcp_toolset))

<a id="nestedatt--tools--agent_toolset_20260401"></a>
### Nested Schema for `tools.agent_toolset_20260401`

Optional:

- `configs` (Attributes List) Per-tool configuration overrides. (see [below for nested schema](#nestedatt--tools--agent_toolset_20260401--configs))
- `default_config` (Attributes) Default configuration applied to all tools in this set. (see [below for nested schema](#nestedatt--tools--agent_toolset_20260401--default_config))

<a id="nestedatt--tools--agent_toolset_20260401--configs"></a>
### Nested Schema for `tools.agent_toolset_20260401.configs`

Optional:

- `bash` (Attributes) (see [below for nested schema](#nestedatt--tools--agent_toolset_20260401--configs--bash))
- `edit` (Attributes) (see [below for nested schema](#nestedatt--tools--agent_toolset_20260401--configs--edit))
- `glob` (Attributes) (see [below for nested schema](#nestedatt--tools--agent_toolset_20260401--configs--glob))
- `grep` (Attributes) (see [below for nested schema](#nestedatt--tools--agent_toolset_20260401--configs--grep))
- `read` (Attributes) (see [below for nested schema](#nestedatt--tools--agent_toolset_20260401--configs--read))
- `web_fetch` (Attributes) (see [below for nested schema](#nestedatt--tools--agent_toolset_20260401--configs--web_fetch))
- `web_search` (Attributes) (see [below for nested schema](#nestedatt--tools--agent_toolset_20260401--configs--web_search))
- `write` (Attributes) (see [below for nested schema](#nestedatt--tools--agent_toolset_20260401--configs--write))
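
Per-tool entries override `default_config`, which makes an allowlist possible. A minimal sketch of a read-only toolset, assuming `default_config` accepts an `enabled` flag (confirm against its schema) and that each `configs` element sets one tool:

```terraform
resource "anthropic_beta_agent" "read_only" {
  name  = "Read-Only Agent"
  model = { id = "claude-opus-5-5" }

  tools = [{
    agent_toolset_20260401 = {
      # Assumed attribute: turns every tool in the set off by default.
      default_config = { enabled = false }

      # Re-enable only these tools (assumption: one tool per element).
      configs = [
        { read = { enabled = true } },
        { glob = { enabled = true } },
        { grep = { enabled = true } },
      ]
    }
  }]
}
```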

<a id="nestedatt--tools--agent_toolset_20260401--configs--bash"></a>
### Nested Schema for `tools.agent_toolset_20260401.configs.bash`

Optional:

- `enabled` (Boolean) Whether this tool is enabled and available to Claude. Overrides the `default_config` setting.
- `permission_policy` (Attributes) Permission policy for this tool. Controls whether tool calls are auto-approved or require confirmation. (see [below for nested schema](#nestedatt--tools--agent_toolset_20260401--configs--bash--permission_policy))

<a id="nestedatt--tools--agent_toolset_20260401--configs--bash--permission_policy"></a>
### Nested Schema for `tools.agent_toolset_20260401.configs.bash.permission_policy`

Optional:

- `always_allow` (Attributes) (see [below for nested schema](#nestedatt--tools--agent_toolset_20260401--configs--bash--permission_policy--always_allow))
- `always_ask` (Attributes) (see [below for nested schema](#nestedatt--tools--agent_toolset_20260401--configs--bash--permission_policy--always_ask))
- `auto` (Attributes) (see [below for nested schema](#nestedatt--tools--agent_toolset_20260401--configs--bash--permission_policy--auto))
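
A policy is selected by setting its variant to an empty object. A minimal sketch that asks for confirmation on `bash` calls while auto-approving `read`, assuming `always_ask` and `always_allow` behave as their names suggest; the label and name are placeholders.

```terraform
resource "anthropic_beta_agent" "guarded" {
  name  = "Guarded Agent"
  model = { id = "claude-opus-5-5" }

  tools = [{
    agent_toolset_20260401 = {
      configs = [
        # Assumed: each bash call requires confirmation.
        { bash = { permission_policy = { always_ask = {} } } },
        # Assumed: read calls are auto-approved.
        { read = { permission_policy = { always_allow = {} } } },
      ]
    }
  }]
}
```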

<a id="nestedatt--tools--agent_toolset_20260401--configs--bash--permission_policy--always_allow"></a>
### Nested Schema for `tools.agent_toolset_20260401.configs.bash.permission_policy.always_allow`


<a id="nestedatt--tools--agent_toolset_20260401--configs--bash--permission_policy--always_ask"></a>
### Nested Schema for `tools.agent_toolset_20260401.configs.bash.permission_policy.always_ask`


<a id="nestedatt--tools--agent_toolset_20260401--configs--bash--permission_policy--auto"></a>
### Nested Schema for `tools.agent_toolset_20260401.configs.bash.permission_policy.auto`




<a id="nestedatt--tools--agent_toolset_20260401--configs--edit"></a>
### Nested Schema for `tools.agent_toolset_20260401.configs.edit`

Optional:

- `enabled` (Boolean) Whether this tool is enabled and available to Claude. Overrides the `default_config` setting.
- `permission_policy` (Attributes) Permission policy for this tool. Controls whether tool calls are auto-approved or require confirmation. (see [below for nested schema](#nestedatt--tools--agent_toolset_20260401--configs--edit--permission_policy))

<a id="nestedatt--tools--agent_toolset_20260401--configs--edit--permission_policy"></a>
### Nested Schema for `tools.agent_toolset_20260401.configs.edit.permission_policy`

Optional:

- `always_allow` (Attributes) (see [below for nested schema](#nestedatt--tools--agent_toolset_20260401--configs--edit--permission_policy--always_allow))
- `always_ask` (Attributes) (see [below for nested schema](#nestedatt--tools--agent_toolset_20260401--configs--edit--permission_policy--always_ask))
- `auto` (Attributes) (see [below for nested schema](#nestedatt--tools--agent_toolset_20260401--configs--edit--permission_policy--auto))

<a id="nestedatt--tools--agent_toolset_20260401--configs--edit--permission_policy--always_allow"></a>
### Nested Schema for `tools.agent_toolset_20260401.configs.edit.permission_policy.always_allow`


<a id="nestedatt--tools--agent_toolset_20260401--configs--edit--permission_policy--always_ask"></a>
### Nested Schema for `tools.agent_toolset_20260401.configs.edit.permission_policy.always_ask`


<a id="nestedatt--tools--agent_toolset_20260401--configs--edit--permission_policy--auto"></a>
### Nested Schema for `tools.agent_toolset_20260401.configs.edit.permission_policy.auto`




<a id="nestedatt--tools--agent_toolset_20260401--configs--glob"></a>
### Nested Schema for `tools.agent_toolset_20260401.configs.glob`

Optional:

- `enabled` (Boolean) Whether this tool is enabled and available to Claude. Overrides the `default_config` setting.
- `permission_policy` (Attributes) Permission policy for this tool. Controls whether tool calls are auto-approved or require confirmation. (see [below for nested schema](#nestedatt--tools--agent_toolset_20260401--configs--glob--permission_policy))

<a id="nestedatt--tools--agent_toolset_20260401--configs--glob--permission_policy"></a>
### Nested Schema for `tools.agent_toolset_20260401.configs.glob.permission_policy`

Optional:

- `always_allow` (Attributes) (see [below for nested schema](#nestedatt--tools--agent_toolset_20260401--configs--glob--permission_policy--always_allow))
- `always_ask` (Attributes) (see [below for nested schema](#nestedatt--tools--agent_toolset_20260401--configs--glob--permission_policy--always_ask))
- `auto` (Attributes) (see [below for nested schema](#nestedatt--tools--agent_toolset_20260401--configs--glob--permission_policy--auto))

<a id="nestedatt--tools--agent_toolset_20260401--configs--glob--permission_policy--always_allow"></a>
### Nested Schema for `tools.agent_toolset_20260401.configs.glob.permission_policy.always_allow`


<a id="nestedatt--tools--agent_toolset_20260401--configs--glob--permission_policy--always_ask"></a>
### Nested Schema for `tools.agent_toolset_20260401.configs.glob.permission_policy.always_ask`


<a id="nestedatt--tools--agent_toolset_20260401--configs--glob--permission_policy--auto"></a>
### Nested Schema for `tools.agent_toolset_20260401.configs.glob.permission_policy.auto`




<a id="nestedatt--tools--agent_toolset_20260401--configs--grep"></a>
### Nested Schema for `tools.agent_toolset_20260401.configs.grep`

Optional:

- `enabled` (Boolean) Whether this tool is enabled and available to Claude. Overrides the `default_config` setting.
- `permission_policy` (Attributes) Permission policy for this tool. Controls whether tool calls are auto-approved or require confirmation. (see [below for nested schema](#nestedatt--tools--agent_toolset_20260401--configs--grep--permission_policy))

<a id="nestedatt--tools--agent_toolset_20260401--configs--grep--permission_policy"></a>
### Nested Schema for `tools.agent_toolset_20260401.configs.grep.permission_policy`

Optional:

- `always_allow` (Attributes) (see [below for nested schema](#nestedatt--tools--agent_toolset_20260401--configs--grep--permission_policy--always_allow))
- `always_ask` (Attributes) (see [below for nested schema](#nestedatt--tools--agent_toolset_20260401--configs--grep--permission_policy--always_ask))
- `auto` (Attributes) (see [below for nested schema](#nestedatt--tools--agent_toolset_20260401--configs--grep--permission_policy--auto))

<a id="nestedatt--tools--agent_toolset_20260401--configs--grep--permission_policy--always_allow"></a>
### Nested Schema for `tools.agent_toolset_20260401.configs.grep.permission_policy.always_allow`


<a id="nestedatt--tools--agent_toolset_20260401--configs--grep--permission_policy--always_ask"></a>
### Nested Schema for `tools.agent_toolset_20260401.configs.grep.permission_policy.always_ask`


<a id="nestedatt--tools--agent_toolset_20260401--configs--grep--permission_policy--auto"></a>
### Nested Schema for `tools.agent_toolset_20260401.configs.grep.permission_policy.auto`




<a id="nestedatt--tools--agent_toolset_20260401--configs--read"></a>
### Nested Schema for `tools.agent_toolset_20260401.configs.read`

Optional:

- `enabled` (Boolean) Whether this tool is enabled and available to Claude. Overrides the `default_config` setting.
- `permission_policy` (Attributes) Permission policy for this tool. Controls whether tool calls are auto-approved or require confirmation. (see [below for nested schema](#nestedatt--tools--agent_toolset_20260401--configs--read--permission_policy))

<a id="nestedatt--tools--agent_toolset_20260401--configs--read--permission_policy"></a>
### Nested Schema for `tools.agent_toolset_20260401.configs.read.permission_policy`

Optional:

- `always_allow` (Attributes) (see [below for nested schema](#nestedatt--tools--agent_toolset_20260401--configs--read--permission_policy--always_allow))
- `always_ask` (Attributes) (see [below for nested schema](#nestedatt--tools--agent_toolset_20260401--configs--read--permission_policy--always_ask))
- `auto` (Attributes) (see [below for nested schema](#nestedatt--tools--agent_toolset_20260401--configs--read--permission_policy--auto))

<a id="nestedatt--tools--agent_toolset_20260401--configs--read--permission_policy--always_allow"></a>
### Nested Schema for `tools.agent_toolset_20260401.configs.read.permission_policy.always_allow`


<a id="nestedatt--tools--agent_toolset_20260401--configs--read--permission_policy--always_ask"></a>
### Nested Schema for `tools.agent_toolset_20260401.configs.read.permission_policy.always_ask`


<a id="nestedatt--tools--agent_toolset_20260401--configs--read--permission_policy--auto"></a>
### Nested Schema for `tools.agent_toolset_20260401.configs.read.permission_policy.auto`




<a id="nestedatt--tools--agent_toolset_20260401--configs--web_fetch"></a>
### Nested Schema for `tools.agent_toolset_20260401.configs.web_fetch`

Optional:

- `allowed_domains` (List of String) Only fetch URLs whose host is one of these domains or a subdomain of one. Each entry is a plain hostname like "docs.example.com" (no scheme, port, or path). At most 64 entries; an empty list is rejected (omit the field instead). Cannot be combined with `blocked_domains`.
- `blocked_domains` (List of String) Never fetch URLs whose host is one of these domains or a subdomain of one. Each entry is a plain hostname like "ads.example.com" (no scheme, port, or path). At most 64 entries; an empty list is rejected (omit the field instead). Cannot be combined with `allowed_domains`.
- `enabled` (Boolean) Whether this tool is enabled and available to Claude. Overrides the `default_config` setting.
- `max_content_tokens` (Number) Maximum number of tokens of fetched text content to include in context per call. Does not apply to binary content such as PDFs.
- `permission_policy` (Attributes) Permission policy for this tool. Controls whether tool calls are auto-approved or require confirmation. (see [below for nested schema](#nestedatt--tools--agent_toolset_20260401--configs--web_fetch--permission_policy))
- `url_sources` (Attributes) Which sources contribute URLs the tool may fetch. Omit to allow every source. (see [below for nested schema](#nestedatt--tools--agent_toolset_20260401--configs--web_fetch--url_sources))
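
Domain filters and the token cap can be combined to narrow what the tool brings into context. A minimal sketch using an allowlist; the hostname, the limit of 20000 tokens, the label, and the name are illustrative values only.

```terraform
resource "anthropic_beta_agent" "docs_fetcher" {
  name  = "Docs Fetcher"
  model = { id = "claude-opus-5-5" }

  tools = [{
    agent_toolset_20260401 = {
      configs = [{
        web_fetch = {
          # Plain hostname; subdomains also match.
          # `blocked_domains` cannot be set alongside this.
          allowed_domains = ["docs.example.com"]

          # Illustrative cap on fetched text per call; PDFs are not affected.
          max_content_tokens = 20000
        }
      }]
    }
  }]
}
```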

<a id="nestedatt--tools--agent_toolset_20260401--configs--web_fetch--permission_policy"></a>
### Nested Schema for `tools.agent_toolset_20260401.configs.web_fetch.permission_policy`

Optional:

- `always_allow` (Attributes) (see [below for nested schema](#nestedatt--tools--agent_toolset_20260401--configs--web_fetch--permission_policy--always_allow))
- `always_ask` (Attributes) (see [below for nested schema](#nestedatt--tools--agent_toolset_20260401--configs--web_fetch--permission_policy--always_ask))
- `auto` (Attributes) (see [below for nested schema](#nestedatt--tools--agent_toolset_20260401--configs--web_fetch--permission_policy--auto))

<a id="nestedatt--tools--agent_toolset_20260401--configs--web_fetch--permission_policy--always_allow"></a>
### Nested Schema for `tools.agent_toolset_20260401.configs.web_fetch.permission_policy.always_allow`


<a id="nestedatt--tools--agent_toolset_20260401--configs--web_fetch--permission_policy--always_ask"></a>
### Nested Schema for `tools.agent_toolset_20260401.configs.web_fetch.permission_policy.always_ask`


<a id="nestedatt--tools--agent_toolset_20260401--configs--web_fetch--permission_policy--auto"></a>
### Nested Schema for `tools.agent_toolset_20260401.configs.web_fetch.permission_policy.auto`



<a id="nestedatt--tools--agent_toolset_20260401--configs--web_fetch--url_sources"></a>
### Nested Schema for `tools.agent_toolset_20260401.configs.web_fetch.url_sources`

Optional:

- `client_tool_results` (Attributes) Which custom tools' results contribute URLs that may be fetched: `all` (the default), `none`, or an `only` or `except` list. Each name in a list must be a custom tool in the same `tools` array. (see [below for nested schema](#nestedatt--tools--agent_toolset_20260401--configs--web_fetch--url_sources--client_tool_results))
- `server_tool_results` (Attributes) Which server tools' results (`web_search`, `web_fetch`) contribute URLs that may be fetched: `all` (the default), `none`, or an `only` or `except` list. Each name in a list must be `web_search` or `web_fetch`. (see [below for nested schema](#nestedatt--tools--agent_toolset_20260401--configs--web_fetch--url_sources--server_tool_results))
- `user_input` (Attributes) Whether URLs in the text of user messages may be fetched: `all` (the default) or `none`. (see [below for nested schema](#nestedatt--tools--agent_toolset_20260401--configs--web_fetch--url_sources--user_input))
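
The three sources can be restricted independently. The following sketch aims to allow fetching only URLs returned by `web_search`. The local name `search_only_url_sources` is hypothetical, and the sketch assumes each source takes one variant, with `none` written as an empty object.

```terraform
locals {
  # Hypothetical local name; intended as the value of `url_sources`.
  search_only_url_sources = {
    # Assumption: `none` is selected with an empty object.
    user_input          = { none = {} } # ignore URLs in user messages
    client_tool_results = { none = {} } # ignore URLs from custom tool results

    # Accept URLs from web_search results, but not from web_fetch results.
    server_tool_results = {
      only = { tools = [{ name = "web_search" }] }
    }
  }
}
```

Each source defaults to `all`, so a source left out of this object still contributes URLs.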

<a id="nestedatt--tools--agent_toolset_20260401--configs--web_fetch--url_sources--client_tool_results"></a>
### Nested Schema for `tools.agent_toolset_20260401.configs.web_fetch.url_sources.client_tool_results`

Optional:

- `all` (Attributes) (see [below for nested schema](#nestedatt--tools--agent_toolset_20260401--configs--web_fetch--url_sources--client_tool_results--all))
- `except` (Attributes) (see [below for nested schema](#nestedatt--tools--agent_toolset_20260401--configs--web_fetch--url_sources--client_tool_results--except))
- `none` (Attributes) (see [below for nested schema](#nestedatt--tools--agent_toolset_20260401--configs--web_fetch--url_sources--client_tool_results--none))
- `only` (Attributes) (see [below for nested schema](#nestedatt--tools--agent_toolset_20260401--configs--web_fetch--url_sources--client_tool_results--only))

<a id="nestedatt--tools--agent_toolset_20260401--configs--web_fetch--url_sources--client_tool_results--all"></a>
### Nested Schema for `tools.agent_toolset_20260401.configs.web_fetch.url_sources.client_tool_results.all`


<a id="nestedatt--tools--agent_toolset_20260401--configs--web_fetch--url_sources--client_tool_results--except"></a>
### Nested Schema for `tools.agent_toolset_20260401.configs.web_fetch.url_sources.client_tool_results.except`

Optional:

- `tools` (Attributes List) The tools whose results do not contribute URLs. Between 1 and 128 entries, each with a unique name. An empty list is rejected; use `all` to exclude no tools. (see [below for nested schema](#nestedatt--tools--agent_toolset_20260401--configs--web_fetch--url_sources--client_tool_results--except--tools))
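
A minimal sketch of an `except` list that accepts URLs from every custom tool but one. The local name and the tool name `read_inbox` are hypothetical; the sketch assumes a custom tool with that exact name exists in the same `tools` array.

```terraform
locals {
  # Hypothetical local name; intended as the value of `client_tool_results`.
  client_results_except_inbox = {
    except = {
      # Assumption: `read_inbox` is a custom tool in the same `tools` array.
      tools = [{ name = "read_inbox" }]
    }
  }
}
```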

<a id="nestedatt--tools--agent_toolset_20260401--configs--web_fetch--url_sources--client_tool_results--except--tools"></a>
### Nested Schema for `tools.agent_toolset_20260401.configs.web_fetch.url_sources.client_tool_results.except.tools`

Required:

- `name` (String) Name of the tool. Matched exactly (case-sensitive).



<a id="nestedatt--tools--agent_toolset_20260401--configs--web_fetch--url_sources--client_tool_results--none"></a>
### Nested Schema for `tools.agent_toolset_20260401.configs.web_fetch.url_sources.client_tool_results.none`


<a id="nestedatt--tools--agent_toolset_20260401--configs--web_fetch--url_sources--client_tool_results--only"></a>
### Nested Schema for `tools.agent_toolset_20260401.configs.web_fetch.url_sources.client_tool_results.only`

Optional:

- `tools` (Attributes List) The tools whose results contribute URLs. Between 1 and 128 entries, each with a unique name. An empty list is rejected; use `none` to exclude every tool. (see [below for nested schema](#nestedatt--tools--agent_toolset_20260401--configs--web_fetch--url_sources--client_tool_results--only--tools))

<a id="nestedatt--tools--agent_toolset_20260401--configs--web_fetch--url_sources--client_tool_results--only--tools"></a>
### Nested Schema for `tools.agent_toolset_20260401.configs.web_fetch.url_sources.client_tool_results.only.tools`

Required:

- `name` (String) Name of the tool. Matched exactly (case-sensitive).




<a id="nestedatt--tools--agent_toolset_20260401--configs--web_fetch--url_sources--server_tool_results"></a>
### Nested Schema for `tools.agent_toolset_20260401.configs.web_fetch.url_sources.server_tool_results`

Optional:

- `all` (Attributes) (see [below for nested schema](#nestedatt--tools--agent_toolset_20260401--configs--web_fetch--url_sources--server_tool_results--all))
- `except` (Attributes) (see [below for nested schema](#nestedatt--tools--agent_toolset_20260401--configs--web_fetch--url_sources--server_tool_results--except))
- `none` (Attributes) (see [below for nested schema](#nestedatt--tools--agent_toolset_20260401--configs--web_fetch--url_sources--server_tool_results--none))
- `only` (Attributes) (see [below for nested schema](#nestedatt--tools--agent_toolset_20260401--configs--web_fetch--url_sources--server_tool_results--only))

<a id="nestedatt--tools--agent_toolset_20260401--configs--web_fetch--url_sources--server_tool_results--all"></a>
### Nested Schema for `tools.agent_toolset_20260401.configs.web_fetch.url_sources.server_tool_results.all`


<a id="nestedatt--tools--agent_toolset_20260401--configs--web_fetch--url_sources--server_tool_results--except"></a>
### Nested Schema for `tools.agent_toolset_20260401.configs.web_fetch.url_sources.server_tool_results.except`

Optional:

- `tools` (Attributes List) The tools whose results do not contribute URLs. Between 1 and 128 entries, each with a unique name. An empty list is rejected; use `all` to exclude no tools. (see [below for nested schema](#nestedatt--tools--agent_toolset_20260401--configs--web_fetch--url_sources--server_tool_results--except--tools))

<a id="nestedatt--tools--agent_toolset_20260401--configs--web_fetch--url_sources--server_tool_results--except--tools"></a>
### Nested Schema for `tools.agent_toolset_20260401.configs.web_fetch.url_sources.server_tool_results.except.tools`

Required:

- `name` (String) Name of the tool. Matched exactly (case-sensitive).



<a id="nestedatt--tools--agent_toolset_20260401--configs--web_fetch--url_sources--server_tool_results--none"></a>
### Nested Schema for `tools.agent_toolset_20260401.configs.web_fetch.url_sources.server_tool_results.none`


<a id="nestedatt--tools--agent_toolset_20260401--configs--web_fetch--url_sources--server_tool_results--only"></a>
### Nested Schema for `tools.agent_toolset_20260401.configs.web_fetch.url_sources.server_tool_results.only`

Optional:

- `tools` (Attributes List) The tools whose results contribute URLs. Between 1 and 128 entries, each with a unique name. An empty list is rejected; use `none` to exclude every tool. (see [below for nested schema](#nestedatt--tools--agent_toolset_20260401--configs--web_fetch--url_sources--server_tool_results--only--tools))

<a id="nestedatt--tools--agent_toolset_20260401--configs--web_fetch--url_sources--server_tool_results--only--tools"></a>
### Nested Schema for `tools.agent_toolset_20260401.configs.web_fetch.url_sources.server_tool_results.only.tools`

Required:

- `name` (String) Name of the tool. Matched exactly (case-sensitive).




<a id="nestedatt--tools--agent_toolset_20260401--configs--web_fetch--url_sources--user_input"></a>
### Nested Schema for `tools.agent_toolset_20260401.configs.web_fetch.url_sources.user_input`

Optional:

- `all` (Attributes) (see [below for nested schema](#nestedatt--tools--agent_toolset_20260401--configs--web_fetch--url_sources--user_input--all))
- `none` (Attributes) (see [below for nested schema](#nestedatt--tools--agent_toolset_20260401--configs--web_fetch--url_sources--user_input--none))

<a id="nestedatt--tools--agent_toolset_20260401--configs--web_fetch--url_sources--user_input--all"></a>
### Nested Schema for `tools.agent_toolset_20260401.configs.web_fetch.url_sources.user_input.all`


<a id="nestedatt--tools--agent_toolset_20260401--configs--web_fetch--url_sources--user_input--none"></a>
### Nested Schema for `tools.agent_toolset_20260401.configs.web_fetch.url_sources.user_input.none`





<a id="nestedatt--tools--agent_toolset_20260401--configs--web_search"></a>
### Nested Schema for `tools.agent_toolset_20260401.configs.web_search`

Optional:

- `allowed_domains` (List of String) Only return search results whose host is one of these domains or a subdomain of one. Each entry is a plain hostname like `docs.example.com` (no scheme or port; an optional path suffix is accepted). At most 64 entries; an empty list is rejected (omit the field instead). Cannot be combined with `blocked_domains`.
- `blocked_domains` (List of String) Never return search results whose host is one of these domains or a subdomain of one. Each entry is a plain hostname like `ads.example.com` (no scheme or port; an optional path suffix is accepted). At most 64 entries; an empty list is rejected (omit the field instead). Cannot be combined with `allowed_domains`.
- `enabled` (Boolean) Whether this tool is enabled and available to Claude. Overrides the `default_config` setting.
- `permission_policy` (Attributes) Permission policy for this tool. Controls whether tool calls are auto-approved or require confirmation. (see [below for nested schema](#nestedatt--tools--agent_toolset_20260401--configs--web_search--permission_policy))
- `user_location` (Attributes) Approximate user location for search result localization. (see [below for nested schema](#nestedatt--tools--agent_toolset_20260401--configs--web_search--user_location))
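
A minimal sketch that restricts search to an allowlist and localizes results, written as a local value intended for the `web_search` attribute under `configs`. The local name, the path suffix, and the location values are hypothetical.

```terraform
locals {
  # Hypothetical local name; intended as the value of `web_search` under `configs`.
  web_search_config = {
    enabled = true

    # No scheme or port; the second entry uses a hypothetical path suffix.
    # `blocked_domains` must stay unset.
    allowed_domains = ["docs.example.com", "example.org/blog"]

    # Hypothetical location values.
    user_location = {
      city     = "San Francisco"
      region   = "California"
      country  = "US" # two-letter ISO 3166-1 code, uppercase
      timezone = "America/Los_Angeles"
    }
  }
}
```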

<a id="nestedatt--tools--agent_toolset_20260401--configs--web_search--permission_policy"></a>
### Nested Schema for `tools.agent_toolset_20260401.configs.web_search.permission_policy`

Optional:

- `always_allow` (Attributes) (see [below for nested schema](#nestedatt--tools--agent_toolset_20260401--configs--web_search--permission_policy--always_allow))
- `always_ask` (Attributes) (see [below for nested schema](#nestedatt--tools--agent_toolset_20260401--configs--web_search--permission_policy--always_ask))
- `auto` (Attributes) (see [below for nested schema](#nestedatt--tools--agent_toolset_20260401--configs--web_search--permission_policy--auto))

<a id="nestedatt--tools--agent_toolset_20260401--configs--web_search--permission_policy--always_allow"></a>
### Nested Schema for `tools.agent_toolset_20260401.configs.web_search.permission_policy.always_allow`


<a id="nestedatt--tools--agent_toolset_20260401--configs--web_search--permission_policy--always_ask"></a>
### Nested Schema for `tools.agent_toolset_20260401.configs.web_search.permission_policy.always_ask`


<a id="nestedatt--tools--agent_toolset_20260401--configs--web_search--permission_policy--auto"></a>
### Nested Schema for `tools.agent_toolset_20260401.configs.web_search.permission_policy.auto`



<a id="nestedatt--tools--agent_toolset_20260401--configs--web_search--user_location"></a>
### Nested Schema for `tools.agent_toolset_20260401.configs.web_search.user_location`

Optional:

- `city` (String) City name.
- `country` (String) Two-letter ISO 3166-1 alpha-2 country code in uppercase, e.g. `US`.
- `region` (String) Region or state name.
- `timezone` (String) IANA timezone identifier, e.g. `America/Los_Angeles`.



<a id="nestedatt--tools--agent_toolset_20260401--configs--write"></a>
### Nested Schema for `tools.agent_toolset_20260401.configs.write`

Optional:

- `enabled` (Boolean) Whether this tool is enabled and available to Claude. Overrides the `default_config` setting.
- `permission_policy` (Attributes) Permission policy for this tool. Controls whether tool calls are auto-approved or require confirmation. (see [below for nested schema](#nestedatt--tools--agent_toolset_20260401--configs--write--permission_policy))

<a id="nestedatt--tools--agent_toolset_20260401--configs--write--permission_policy"></a>
### Nested Schema for `tools.agent_toolset_20260401.configs.write.permission_policy`

Optional:

- `always_allow` (Attributes) (see [below for nested schema](#nestedatt--tools--agent_toolset_20260401--configs--write--permission_policy--always_allow))
- `always_ask` (Attributes) (see [below for nested schema](#nestedatt--tools--agent_toolset_20260401--configs--write--permission_policy--always_ask))
- `auto` (Attributes) (see [below for nested schema](#nestedatt--tools--agent_toolset_20260401--configs--write--permission_policy--auto))

<a id="nestedatt--tools--agent_toolset_20260401--configs--write--permission_policy--always_allow"></a>
### Nested Schema for `tools.agent_toolset_20260401.configs.write.permission_policy.always_allow`


<a id="nestedatt--tools--agent_toolset_20260401--configs--write--permission_policy--always_ask"></a>
### Nested Schema for `tools.agent_toolset_20260401.configs.write.permission_policy.always_ask`


<a id="nestedatt--tools--agent_toolset_20260401--configs--write--permission_policy--auto"></a>
### Nested Schema for `tools.agent_toolset_20260401.configs.write.permission_policy.auto`





<a id="nestedatt--tools--agent_toolset_20260401--default_config"></a>
### Nested Schema for `tools.agent_toolset_20260401.default_config`

Optional:

- `enabled` (Boolean) Whether tools are enabled and available to Claude by default. Defaults to `true`. Removing this attribute from the configuration keeps the current value, but editing or moving the list entry can reset it.
- `permission_policy` (Attributes) Default permission policy for tools. Controls whether tool calls are auto-approved or require confirmation. Defaults to `always_allow`. (see [below for nested schema](#nestedatt--tools--agent_toolset_20260401--default_config--permission_policy))
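
A minimal sketch that changes the toolset-wide policy from `always_allow` to `always_ask`. The resource label and agent name are hypothetical, the `model` values are copied from the example usage, and the sketch assumes a policy variant is selected with an empty object.

```terraform
# Hypothetical resource label and agent name.
resource "anthropic_beta_agent" "cautious" {
  name = "Cautious Agent"
  model = {
    id     = "claude-opus-5-5"
    effort = { high = {} }
    speed  = "standard"
  }

  tools = [{
    agent_toolset_20260401 = {
      default_config = {
        enabled = true

        # Assumption: a single variant is selected with an empty object.
        permission_policy = { always_ask = {} }
      }
    }
  }]
}
```

Setting `enabled` explicitly keeps its value defined by the configuration even if the list entry is edited or moved.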

<a id="nestedatt--tools--agent_toolset_20260401--default_config--permission_policy"></a>
### Nested Schema for `tools.agent_toolset_20260401.default_config.permission_policy`

Optional:

- `always_allow` (Attributes) (see [below for nested schema](#nestedatt--tools--agent_toolset_20260401--default_config--permission_policy--always_allow))
- `always_ask` (Attributes) (see [below for nested schema](#nestedatt--tools--agent_toolset_20260401--default_config--permission_policy--always_ask))
- `auto` (Attributes) (see [below for nested schema](#nestedatt--tools--agent_toolset_20260401--default_config--permission_policy--auto))

<a id="nestedatt--tools--agent_toolset_20260401--default_config--permission_policy--always_allow"></a>
### Nested Schema for `tools.agent_toolset_20260401.default_config.permission_policy.always_allow`


<a id="nestedatt--tools--agent_toolset_20260401--default_config--permission_policy--always_ask"></a>
### Nested Schema for `tools.agent_toolset_20260401.default_config.permission_policy.always_ask`


<a id="nestedatt--tools--agent_toolset_20260401--default_config--permission_policy--auto"></a>
### Nested Schema for `tools.agent_toolset_20260401.default_config.permission_policy.auto`





<a id="nestedatt--tools--custom"></a>
### Nested Schema for `tools.custom`

Optional:

- `description` (String) Description of what the tool does, shown to the agent to help it decide when to use the tool.
- `input_schema` (String) JSON Schema defining the expected input parameters for the tool.
- `name` (String) Unique name for the tool. 1-128 characters; letters, digits, underscores, and hyphens.
- `permission_policy` (Attributes) Permission policy for this tool, evaluated by the server for each call. Defaults to `always_allow`. The decision is reported in `evaluated_permission` on the call's `agent.custom_tool_use` event:
  - On allow, the client runs the tool and sends `user.custom_tool_result`.
  - On ask, the client first answers with `user.tool_confirmation` naming the event ID and, if it allowed the call, runs the tool and sends `user.custom_tool_result` for the same ID.
  - On deny, the client does not run the tool: the server itself closes the call with an error result, any result the client sends for that ID has no effect, and the agent continues.

  Removing this attribute resets it to the default, except on Amazon Bedrock. There, removing it keeps the current value, but editing or moving the list entry can reset it. (see [below for nested schema](#nestedatt--tools--custom--permission_policy))
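
A minimal sketch of a custom tool definition. The resource label, agent name, tool name `lookup_order`, and its `order_id` parameter are hypothetical. Because `input_schema` is a string, the sketch assumes it holds JSON-encoded text and builds it with Terraform's `jsonencode` function.

```terraform
# Hypothetical resource label and agent name.
resource "anthropic_beta_agent" "support" {
  name = "Support Agent"
  model = {
    id     = "claude-opus-5-5"
    effort = { high = {} }
    speed  = "standard"
  }

  tools = [{
    custom = {
      # Hypothetical tool; the client is responsible for running it.
      name        = "lookup_order"
      description = "Look up the status of an order by its ID."

      # Assumption: the schema is passed as a JSON-encoded string.
      input_schema = jsonencode({
        type = "object"
        properties = {
          order_id = { type = "string", description = "The order to look up." }
        }
        required = ["order_id"]
      })

      # Assumption: a single variant is selected with an empty object.
      permission_policy = { always_ask = {} }
    }
  }]
}
```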

<a id="nestedatt--tools--custom--permission_policy"></a>
### Nested Schema for `tools.custom.permission_policy`

Optional:

- `always_allow` (Attributes) (see [below for nested schema](#nestedatt--tools--custom--permission_policy--always_allow))
- `always_ask` (Attributes) (see [below for nested schema](#nestedatt--tools--custom--permission_policy--always_ask))
- `auto` (Attributes) (see [below for nested schema](#nestedatt--tools--custom--permission_policy--auto))

<a id="nestedatt--tools--custom--permission_policy--always_allow"></a>
### Nested Schema for `tools.custom.permission_policy.always_allow`


<a id="nestedatt--tools--custom--permission_policy--always_ask"></a>
### Nested Schema for `tools.custom.permission_policy.always_ask`


<a id="nestedatt--tools--custom--permission_policy--auto"></a>
### Nested Schema for `tools.custom.permission_policy.auto`




<a id="nestedatt--tools--mcp_toolset"></a>
### Nested Schema for `tools.mcp_toolset`

Optional:

- `configs` (Attributes List) Per-tool configuration overrides. (see [below for nested schema](#nestedatt--tools--mcp_toolset--configs))
- `default_config` (Attributes) Default configuration for all tools from this server. (see [below for nested schema](#nestedatt--tools--mcp_toolset--default_config))
- `mcp_server_name` (String) Name of the MCP server. Must match a server name from the `mcp_servers` array. 1-255 characters.
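
A minimal sketch of an allowlist pattern: disable the server's tools by default, then re-enable one through `configs`. The local name, the server name `docs_server`, and the tool name `search_docs` are hypothetical; the sketch assumes `docs_server` is declared in `mcp_servers`.

```terraform
locals {
  # Hypothetical local name; intended as one entry of the `tools` list.
  docs_toolset = {
    mcp_toolset = {
      # Assumption: a server with this name is declared in `mcp_servers`.
      mcp_server_name = "docs_server"

      # Turn every tool from this server off unless overridden in `configs`.
      default_config = { enabled = false }

      configs = [{
        name              = "search_docs" # hypothetical MCP tool name
        enabled           = true
        permission_policy = { always_allow = {} } # assumption: empty object selects the variant
      }]
    }
  }
}
```

It could then be referenced as `tools = [local.docs_toolset]`.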

<a id="nestedatt--tools--mcp_toolset--configs"></a>
### Nested Schema for `tools.mcp_toolset.configs`

Required:

- `name` (String) Name of the MCP tool to configure. 1-128 characters.

Optional:

- `enabled` (Boolean) Whether this tool is enabled. Overrides the `default_config` setting.
- `permission_policy` (Attributes) Permission policy for this tool. Overrides the `default_config` setting. (see [below for nested schema](#nestedatt--tools--mcp_toolset--configs--permission_policy))

<a id="nestedatt--tools--mcp_toolset--configs--permission_policy"></a>
### Nested Schema for `tools.mcp_toolset.configs.permission_policy`

Optional:

- `always_allow` (Attributes) (see [below for nested schema](#nestedatt--tools--mcp_toolset--configs--permission_policy--always_allow))
- `always_ask` (Attributes) (see [below for nested schema](#nestedatt--tools--mcp_toolset--configs--permission_policy--always_ask))
- `auto` (Attributes) (see [below for nested schema](#nestedatt--tools--mcp_toolset--configs--permission_policy--auto))

<a id="nestedatt--tools--mcp_toolset--configs--permission_policy--always_allow"></a>
### Nested Schema for `tools.mcp_toolset.configs.permission_policy.always_allow`


<a id="nestedatt--tools--mcp_toolset--configs--permission_policy--always_ask"></a>
### Nested Schema for `tools.mcp_toolset.configs.permission_policy.always_ask`


<a id="nestedatt--tools--mcp_toolset--configs--permission_policy--auto"></a>
### Nested Schema for `tools.mcp_toolset.configs.permission_policy.auto`




<a id="nestedatt--tools--mcp_toolset--default_config"></a>
### Nested Schema for `tools.mcp_toolset.default_config`

Optional:

- `enabled` (Boolean) Whether tools are enabled by default. Defaults to `true`. Removing this attribute from the configuration keeps the current value, but editing or moving the list entry can reset it.
- `permission_policy` (Attributes) Default permission policy for tools from this server. Defaults to `always_ask`. (see [below for nested schema](#nestedatt--tools--mcp_toolset--default_config--permission_policy))

<a id="nestedatt--tools--mcp_toolset--default_config--permission_policy"></a>
### Nested Schema for `tools.mcp_toolset.default_config.permission_policy`

Optional:

- `always_allow` (Attributes) (see [below for nested schema](#nestedatt--tools--mcp_toolset--default_config--permission_policy--always_allow))
- `always_ask` (Attributes) (see [below for nested schema](#nestedatt--tools--mcp_toolset--default_config--permission_policy--always_ask))
- `auto` (Attributes) (see [below for nested schema](#nestedatt--tools--mcp_toolset--default_config--permission_policy--auto))

<a id="nestedatt--tools--mcp_toolset--default_config--permission_policy--always_allow"></a>
### Nested Schema for `tools.mcp_toolset.default_config.permission_policy.always_allow`


<a id="nestedatt--tools--mcp_toolset--default_config--permission_policy--always_ask"></a>
### Nested Schema for `tools.mcp_toolset.default_config.permission_policy.always_ask`


<a id="nestedatt--tools--mcp_toolset--default_config--permission_policy--auto"></a>
### Nested Schema for `tools.mcp_toolset.default_config.permission_policy.auto`

## Import

Import an existing agent by its ID with the [`terraform import` command](https://developer.hashicorp.com/terraform/cli/commands/import), for example:

```shell
terraform import anthropic_beta_agent.example_beta_agent '<agent_id>'
```
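
On Terraform 1.5 or later, the same import can be sketched declaratively with an `import` block. This assumes the block accepts the same agent ID as the CLI command and that the `example_beta_agent` resource is declared in the configuration.

```terraform
import {
  to = anthropic_beta_agent.example_beta_agent

  # Assumption: same ID format as the `terraform import` command.
  id = "<agent_id>"
}
```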
