---
# generated by https://github.com/hashicorp/terraform-plugin-docs
page_title: "anthropic_beta_bedrock_agent Resource - Anthropic"
subcategory: ""
description: |-
  A Managed Agents agent on Amazon Bedrock.
---

# anthropic_beta_bedrock_agent (Resource)

A Managed Agents `agent` on Amazon Bedrock.

## Example Usage

```terraform
resource "anthropic_beta_bedrock_agent" "example_beta_bedrock_agent" {
  execution_identity = {
    aws_role = { role_arn = "arn:aws:iam::111122223333:role/ExampleAgentRole" }
  }
  model       = { id = "us.anthropic.claude-sonnet-5-5" }
  name        = "My First Agent"
  description = "A general-purpose starter agent."
  metadata    = { foo = "bar" }
  multiagent  = { coordinator = { agents = [{ self = {} }] } }
  skills      = [{ sandbox_path = { path = "/workspace/skills" } }]
  system      = "You are a general-purpose agent that can research, write code, run commands, and use connected tools to complete the user's task end to end."
  tools       = [{ agent_toolset_20260401 = {} }]
}
```

<!-- schema generated by tfplugindocs -->
## Schema

### Required

- `execution_identity` (Attributes) The IAM role in your account that a session of this agent can take when its create-session request names no role (see `execution_identity` on create session). In Terraform, set it as `{ aws_role = { role_arn = "<role ARN>" } }`; the API form is `{"type": "aws_role", "role_arn": "<role ARN>"}`. If a create-agent request names no role, or an empty one, Amazon Bedrock refuses it with a 400 error. This field does not limit the roles of the agent's sessions, because a create-session request can name another role, and it is not the execution role of the session's sandbox. Only a caller that signs in as an IAM role can send a role, so only such a caller can create an agent.
Cannot be updated in place: changing it replaces (destroys and re-creates) the resource. (see [below for nested schema](#nestedatt--execution_identity))
- `model` (Attributes) Model identifier. Amazon Bedrock takes an inference profile ID, such as `us.anthropic.claude-sonnet-5-5`. The prefix of the ID, such as `us.`, `eu.` or `global.`, decides where the model runs. Amazon Bedrock refuses these with a 400 error: a Claude model name (`claude-sonnet-5-5`), an ID with no geography prefix (`anthropic.claude-sonnet-5-5`) and an inference profile ARN. Send the inference profile ID as a string, or as `id` in an object. (see [below for nested schema](#nestedatt--model))
- `name` (String) Human-readable name for the agent.
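
A minimal sketch that sets only the three required attributes might look like the following. It assumes the provider is already configured and signs in as an IAM role; the resource label and agent name are hypothetical, and the role ARN is the placeholder from the example usage.

```terraform
# Hypothetical resource label and name; only the required attributes are set.
resource "anthropic_beta_bedrock_agent" "minimal" {
  name = "Minimal Agent"

  # An inference profile ID with a geography prefix, not a bare model name.
  model = { id = "us.anthropic.claude-sonnet-5-5" }

  # Placeholder ARN: replace it with a role in your own account.
  execution_identity = {
    aws_role = { role_arn = "arn:aws:iam::111122223333:role/ExampleAgentRole" }
  }
}
```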

### Optional

- `betas` (List of String) Values to send in the `anthropic-beta` header, in addition to `managed-agents-2026-04-01` (always sent) and the provider's `betas`. Changing only this list updates the resource in place. If the API stops accepting a value, correct the list and run `terraform apply -refresh=false`.
- `deletion_protection` (Boolean) Whether Terraform refuses to destroy or replace the agent. Destroying or replacing the agent archives it. Defaults to `true`. To destroy or replace the agent, set this to `false` and apply that change first.
- `description` (String) Description of what the agent does.
- `mcp_servers` (Attributes List) MCP servers this agent connects to. Maximum 20. Names must be unique within the array. Every server must be referenced by an `mcp_toolset` in `tools`; unreferenced servers are rejected. Null is treated as an empty array. (see [below for nested schema](#nestedatt--mcp_servers))
- `metadata` (Map of String) Arbitrary key-value metadata. Maximum 16 pairs, with keys up to 64 characters and values up to 512 characters.
- `multiagent` (Attributes) Multiagent orchestration configuration. Amazon Bedrock supports only the `coordinator` type: a request with any other type fails with a 400 error. (see [below for nested schema](#nestedatt--multiagent))
- `skills` (Attributes List) Folders of skills available to the agent. Maximum 20. Null is treated as an empty array. (see [below for nested schema](#nestedatt--skills))
- `system` (String) System prompt for the agent.
- `tools` (Attributes List) Tool configurations available to the agent. Maximum 256. Null is treated as an empty array. `web_fetch` and `web_search` are not supported on Amazon Bedrock: a `configs` entry that names either fails with a 400 error. (see [below for nested schema](#nestedatt--tools))
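
Because `deletion_protection` defaults to `true`, removing an agent takes two applies. The sketch below shows the first step; the resource label, agent name and role ARN are hypothetical.

```terraform
# Hypothetical agent that is about to be destroyed or replaced.
resource "anthropic_beta_bedrock_agent" "retiring" {
  name  = "Retiring Agent"
  model = { id = "us.anthropic.claude-sonnet-5-5" }

  execution_identity = {
    aws_role = { role_arn = "arn:aws:iam::111122223333:role/ExampleAgentRole" }
  }

  # Apply this change on its own before destroying or replacing the agent.
  deletion_protection = false
}
```

Run `terraform apply` with this change, then remove the block or run `terraform destroy`. A change to `execution_identity` replaces the agent, so it needs the same first step.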

### Read-Only

- `archived_at` (String) When the agent was archived. Null if not archived.
- `created_at` (String) When version 1 was created. The same on every version.
- `created_by` (Attributes) The caller that created the agent. The same on every version. Null when no creator was recorded. (see [below for nested schema](#nestedatt--created_by))
- `id` (String) Unique identifier of the agent.
- `resource_arn` (String) ARN of the agent itself, not of an IAM role. It never changes. Null for an agent that was created without one.
- `updated_at` (String) When this version was written.
- `version` (Number) The agent's current version. Starts at 1 and increments when an update changes the agent.
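
Read-only attributes can be exported like any other resource attribute. This sketch assumes the `example_beta_bedrock_agent` resource from the example usage is in the same module; the output names are hypothetical.

```terraform
# Hypothetical output names that expose the agent's computed attributes.
output "agent_id" {
  value = anthropic_beta_bedrock_agent.example_beta_bedrock_agent.id
}

output "agent_version" {
  # Increments when an update changes the agent.
  value = anthropic_beta_bedrock_agent.example_beta_bedrock_agent.version
}

output "agent_arn" {
  # ARN of the agent itself; null if the agent was created without one.
  value = anthropic_beta_bedrock_agent.example_beta_bedrock_agent.resource_arn
}
```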

<a id="nestedatt--execution_identity"></a>
### Nested Schema for `execution_identity`

Required:

- `aws_role` (Attributes) (see [below for nested schema](#nestedatt--execution_identity--aws_role))

<a id="nestedatt--execution_identity--aws_role"></a>
### Nested Schema for `execution_identity.aws_role`

Optional:

- `role_arn` (String) The IAM role's ARN, e.g. `arn:aws:iam::123456789012:role/my-agent-runner`. Maximum 2048 characters.
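
One way to avoid hard-coding the ARN is to look the role up by name. This sketch assumes the `hashicorp/aws` provider is also configured and that a role named `my-agent-runner` already exists; the labels and agent name are hypothetical.

```terraform
# Assumption: the AWS provider is configured and this role already exists.
data "aws_iam_role" "agent_runner" {
  name = "my-agent-runner"
}

# Hypothetical agent that uses the looked-up role.
resource "anthropic_beta_bedrock_agent" "with_lookup" {
  name  = "Role Lookup Agent"
  model = { id = "us.anthropic.claude-sonnet-5-5" }

  execution_identity = {
    aws_role = { role_arn = data.aws_iam_role.agent_runner.arn }
  }
}
```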



<a id="nestedatt--model"></a>
### Nested Schema for `model`

Required:

- `id` (String) The inference profile ID of the model, such as `us.anthropic.claude-sonnet-5-5`.

Optional:

- `effort` (Attributes) How hard Claude works on each inference call. When omitted, the model's default level applies, if the model has one. An agent update that omits it and sends the stored model ID keeps the stored level, if the model still accepts that level. (see [below for nested schema](#nestedatt--model--effort))

Read-Only:

- `inference_geo` (String) Geographic region for model inference. When unset, requests fall through to the workspace's `default_inference_geo`.
- `speed` (String) Inference speed mode. `fast` provides significantly faster output token generation at premium pricing. Defaults to `standard`. Not all models support `fast`; invalid combinations are rejected at create time.
Available values: `standard`, `fast`.
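
A variable validation can catch the three rejected forms of `id` (a Claude model name, an ID with no geography prefix and an ARN) before a request is sent. The variable name is hypothetical, and the pattern is an assumption that covers only those three forms; it does not prove that an ID is valid.

```terraform
# Hypothetical variable for use as: model = { id = var.model_id }
variable "model_id" {
  type    = string
  default = "us.anthropic.claude-sonnet-5-5"

  validation {
    # Assumption: the rejected forms start with "claude-", "anthropic." or "arn:".
    condition     = !can(regex("^(claude-|anthropic\\.|arn:)", var.model_id))
    error_message = "Use an inference profile ID with a geography prefix, such as us., eu. or global."
  }
}
```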

<a id="nestedatt--model--effort"></a>
### Nested Schema for `model.effort`

Optional:

- `high` (Attributes) (see [below for nested schema](#nestedatt--model--effort--high))
- `low` (Attributes) (see [below for nested schema](#nestedatt--model--effort--low))
- `max` (Attributes) (see [below for nested schema](#nestedatt--model--effort--max))
- `medium` (Attributes) (see [below for nested schema](#nestedatt--model--effort--medium))
- `xhigh` (Attributes) (see [below for nested schema](#nestedatt--model--effort--xhigh))
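
Each level has an empty nested schema, so it is selected by assigning it an empty object. The sketch below assumes that exactly one level is set and that the model accepts `high`; the label, name and role ARN are hypothetical.

```terraform
# Hypothetical agent that pins the effort level.
resource "anthropic_beta_bedrock_agent" "high_effort" {
  name = "High Effort Agent"

  model = {
    id = "us.anthropic.claude-sonnet-5-5"
    # Assumption: set exactly one level, and one that the model accepts.
    effort = { high = {} }
  }

  execution_identity = {
    aws_role = { role_arn = "arn:aws:iam::111122223333:role/ExampleAgentRole" }
  }
}
```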

<a id="nestedatt--model--effort--high"></a>
### Nested Schema for `model.effort.high`


<a id="nestedatt--model--effort--low"></a>
### Nested Schema for `model.effort.low`


<a id="nestedatt--model--effort--max"></a>
### Nested Schema for `model.effort.max`


<a id="nestedatt--model--effort--medium"></a>
### Nested Schema for `model.effort.medium`


<a id="nestedatt--model--effort--xhigh"></a>
### Nested Schema for `model.effort.xhigh`




<a id="nestedatt--mcp_servers"></a>
### Nested Schema for `mcp_servers`

Required:

- `aws_agentcore_gateway` (Attributes) (see [below for nested schema](#nestedatt--mcp_servers--aws_agentcore_gateway))

<a id="nestedatt--mcp_servers--aws_agentcore_gateway"></a>
### Nested Schema for `mcp_servers.aws_agentcore_gateway`

Optional:

- `gateway_arn` (String) ARN of the gateway. Each server of an agent must name a different gateway.
- `name` (String) Unique name for this server, referenced by `mcp_toolset` configurations. 1-255 characters.
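
Every server needs a matching `mcp_toolset` entry in `tools`, or the request is rejected. The sketch below pairs the two. The attribute name `mcp_server_name` is an assumption, so check it against the `tools.mcp_toolset` schema; the variable, server name, label and role ARN are hypothetical.

```terraform
# Hypothetical input that holds the ARN of an existing gateway.
variable "gateway_arn" {
  type = string
}

resource "anthropic_beta_bedrock_agent" "with_mcp" {
  name  = "MCP Agent"
  model = { id = "us.anthropic.claude-sonnet-5-5" }

  execution_identity = {
    aws_role = { role_arn = "arn:aws:iam::111122223333:role/ExampleAgentRole" }
  }

  mcp_servers = [{
    aws_agentcore_gateway = {
      name        = "internal-tools" # hypothetical server name
      gateway_arn = var.gateway_arn
    }
  }]

  tools = [{
    # Assumption: the toolset refers to the server through `mcp_server_name`.
    mcp_toolset = { mcp_server_name = "internal-tools" }
  }]
}
```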



<a id="nestedatt--multiagent"></a>
### Nested Schema for `multiagent`

Required:

- `coordinator` (Attributes) (see [below for nested schema](#nestedatt--multiagent--coordinator))

<a id="nestedatt--multiagent--coordinator"></a>
### Nested Schema for `multiagent.coordinator`

Optional:

- `agents` (Attributes List) Agents the coordinator may spawn as session threads. 1–20 entries. In Terraform, each entry sets either `agent` (an `id` and an optional `version`) or `self` (to allow recursive self-invocation). In the API, the equivalent forms are an agent ID string, a versioned `{"type":"agent","id","version"}` reference, and `{"type":"self"}`. Entries must reference distinct agents (after resolving `self` and string forms), with at most one `self`. No two entries can name agents whose names match, ignoring letter case. Referenced agents must exist, must not be archived, and must not themselves have `multiagent` set (depth limit 1). (see [below for nested schema](#nestedatt--multiagent--coordinator--agents))

<a id="nestedatt--multiagent--coordinator--agents"></a>
### Nested Schema for `multiagent.coordinator.agents`

Optional:

- `agent` (Attributes) (see [below for nested schema](#nestedatt--multiagent--coordinator--agents--agent))
- `self` (Attributes) If this entry is replaced with another agent outside Terraform, the plan does not show the change. (see [below for nested schema](#nestedatt--multiagent--coordinator--agents--self))

<a id="nestedatt--multiagent--coordinator--agents--agent"></a>
### Nested Schema for `multiagent.coordinator.agents.agent`

Optional:

- `id` (String) The `agent` ID.
- `version` (Number) The specific `agent` version to use. Must be at least 1 if specified. If you omit it, the entry stays at the version that was latest when you added the agent; if you remove it later, the entry keeps its current version. An omitted version moves to the latest when `id` or the entry's position in the list changes. To follow new versions, set it to the referenced agent's `version` attribute.
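
A sketch of a coordinator that can spawn one worker agent and itself, and that follows new versions of the worker, might look like this. The labels, agent names and role ARN are hypothetical.

```terraform
locals {
  # Placeholder role shared by both hypothetical agents.
  identity = {
    aws_role = { role_arn = "arn:aws:iam::111122223333:role/ExampleAgentRole" }
  }
}

# The worker must not set `multiagent` (depth limit 1).
resource "anthropic_beta_bedrock_agent" "worker" {
  name               = "Worker"
  model              = { id = "us.anthropic.claude-sonnet-5-5" }
  execution_identity = local.identity
}

resource "anthropic_beta_bedrock_agent" "coordinator" {
  name               = "Coordinator"
  model              = { id = "us.anthropic.claude-sonnet-5-5" }
  execution_identity = local.identity

  multiagent = {
    coordinator = {
      agents = [
        {
          agent = {
            id = anthropic_beta_bedrock_agent.worker.id
            # Track the worker's current version instead of pinning one.
            version = anthropic_beta_bedrock_agent.worker.version
          }
        },
        { self = {} }, # at most one `self` entry
      ]
    }
  }
}
```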


<a id="nestedatt--multiagent--coordinator--agents--self"></a>
### Nested Schema for `multiagent.coordinator.agents.self`





<a id="nestedatt--skills"></a>
### Nested Schema for `skills`

Optional:

- `s3_mount` (Attributes) (see [below for nested schema](#nestedatt--skills--s3_mount))
- `sandbox_path` (Attributes) (see [below for nested schema](#nestedatt--skills--sandbox_path))

<a id="nestedatt--skills--s3_mount"></a>
### Nested Schema for `skills.s3_mount`

Optional:

- `mount_path` (String) Where the folder is mounted in the sandbox: a path under `/mnt/` made of letters, digits, `.`, `_`, `-` and `/`, with no empty, `.` or `..` segment and no trailing `/`. Up to 1024 characters in total, and up to 255 characters in each segment. A segment is the text between two `/` characters, or the text after the last `/`. Must not be `/mnt/workspace`, `/mnt/memory`, or anything under either.
- `region` (String) AWS Region of the bucket, such as `us-east-1`.
- `s3_uri` (String) The S3 folder, as `s3://bucket/folder/` with one or more folder names. Up to 1024 characters after any `{session_id}` is filled in. The bucket must be a general purpose bucket; use the bucket's name, not an access point alias. A folder name can be the template variable `{session_id}`. Send those characters as written: the service replaces them with each session's own ID when that session is created.
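
The sketch below mounts a per-session S3 folder of skills. The bucket name, mount path, label and role ARN are hypothetical, and the bucket is assumed to be a general purpose bucket in `us-east-1`.

```terraform
resource "anthropic_beta_bedrock_agent" "with_s3_skills" {
  name  = "S3 Skills Agent"
  model = { id = "us.anthropic.claude-sonnet-5-5" }

  execution_identity = {
    aws_role = { role_arn = "arn:aws:iam::111122223333:role/ExampleAgentRole" }
  }

  skills = [{
    s3_mount = {
      # Hypothetical bucket; the service fills in {session_id} per session.
      s3_uri = "s3://example-skills-bucket/skills/{session_id}/"
      region = "us-east-1"
      # Hypothetical path under /mnt/ with no trailing slash.
      mount_path = "/mnt/skills"
    }
  }]
}
```

Terraform interpolates only `${...}` and `%{...}` sequences, so `{session_id}` is sent unchanged.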


<a id="nestedatt--skills--sandbox_path"></a>
### Nested Schema for `skills.sandbox_path`

Optional:

- `path` (String) Absolute path of the folder. Up to 1024 printable ASCII characters, with no `..` segment and no template variable. Must not be `/mnt/memory` or anything under it, because sessions write there.



<a id="nestedatt--tools"></a>
### Nested Schema for `tools`

Optional:

- `agent_toolset_20260401` (Attributes) (see [below for nested schema](#nestedatt--tools--agent_toolset_20260401))
- `custom` (Attributes) (see [below for nested schema](#nestedatt--tools--custom))
- `mcp_toolset` (Attributes) (see [below for nested schema](#nestedatt--tools--mcp_toolset))
- `memory_toolset_20261030` (Attributes) (see [below for nested schema](#nestedatt--tools--memory_toolset_20261030))

<a id="nestedatt--tools--agent_toolset_20260401"></a>
### Nested Schema for `tools.agent_toolset_20260401`

Optional:

- `configs` (Attributes List) Per-tool configuration overrides. (see [below for nested schema](#nestedatt--tools--agent_toolset_20260401--configs))
- `default_config` (Attributes) Default configuration applied to all tools in this set. (see [below for nested schema](#nestedatt--tools--agent_toolset_20260401--default_config))

<a id="nestedatt--tools--agent_toolset_20260401--configs"></a>
### Nested Schema for `tools.agent_toolset_20260401.configs`

Optional:

- `bash` (Attributes) (see [below for nested schema](#nestedatt--tools--agent_toolset_20260401--configs--bash))
- `edit` (Attributes) (see [below for nested schema](#nestedatt--tools--agent_toolset_20260401--configs--edit))
- `glob` (Attributes) (see [below for nested schema](#nestedatt--tools--agent_toolset_20260401--configs--glob))
- `grep` (Attributes) (see [below for nested schema](#nestedatt--tools--agent_toolset_20260401--configs--grep))
- `read` (Attributes) (see [below for nested schema](#nestedatt--tools--agent_toolset_20260401--configs--read))
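- `web_fetch` (Attributes) Not supported on Amazon Bedrock: an entry that names it fails with a 400 error. (see [below for nested schema](#nestedatt--tools--agent_toolset_20260401--configs--web_fetch))
- `web_search` (Attributes) Not supported on Amazon Bedrock: an entry that names it fails with a 400 error. (see [below for nested schema](#nestedatt--tools--agent_toolset_20260401--configs--web_search))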
- `write` (Attributes) (see [below for nested schema](#nestedatt--tools--agent_toolset_20260401--configs--write))
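
Per-tool overrides can turn off individual tools, for example to keep an agent from running commands or changing files. This sketch assumes that each `configs` entry names one tool and that tools with no entry keep the default configuration; the label, name and role ARN are hypothetical.

```terraform
# Hypothetical agent with the command and file-changing tools turned off.
resource "anthropic_beta_bedrock_agent" "read_only" {
  name  = "Read-Only Agent"
  model = { id = "us.anthropic.claude-sonnet-5-5" }

  execution_identity = {
    aws_role = { role_arn = "arn:aws:iam::111122223333:role/ExampleAgentRole" }
  }

  tools = [{
    agent_toolset_20260401 = {
      # Assumption: one tool per entry; unlisted tools keep their defaults.
      configs = [
        { bash = { enabled = false } },
        { edit = { enabled = false } },
        { write = { enabled = false } },
      ]
    }
  }]
}
```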

<a id="nestedatt--tools--agent_toolset_20260401--configs--bash"></a>
### Nested Schema for `tools.agent_toolset_20260401.configs.bash`

Optional:

- `enabled` (Boolean) Whether this tool is enabled and available to Claude. Overrides the `default_config` setting.
- `permission_policy` (Attributes) Permission policy for this tool. Controls whether tool calls are auto-approved or require confirmation. (see [below for nested schema](#nestedatt--tools--agent_toolset_20260401--configs--bash--permission_policy))

<a id="nestedatt--tools--agent_toolset_20260401--configs--bash--permission_policy"></a>
### Nested Schema for `tools.agent_toolset_20260401.configs.bash.permission_policy`

Optional:

- `always_allow` (Attributes) (see [below for nested schema](#nestedatt--tools--agent_toolset_20260401--configs--bash--permission_policy--always_allow))
- `always_ask` (Attributes) (see [below for nested schema](#nestedatt--tools--agent_toolset_20260401--configs--bash--permission_policy--always_ask))
- `auto` (Attributes) (see [below for nested schema](#nestedatt--tools--agent_toolset_20260401--configs--bash--permission_policy--auto))
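
A policy is selected by assigning it an empty object. The sketch below assumes that exactly one policy is set and that `always_ask` is the one that requires confirmation; the label, name and role ARN are hypothetical.

```terraform
# Hypothetical agent whose shell commands need confirmation.
resource "anthropic_beta_bedrock_agent" "confirm_bash" {
  name  = "Confirm Bash Agent"
  model = { id = "us.anthropic.claude-sonnet-5-5" }

  execution_identity = {
    aws_role = { role_arn = "arn:aws:iam::111122223333:role/ExampleAgentRole" }
  }

  tools = [{
    agent_toolset_20260401 = {
      configs = [{
        bash = {
          enabled = true
          # Assumption: always_ask requires confirmation of each call.
          permission_policy = { always_ask = {} }
        }
      }]
    }
  }]
}
```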

<a id="nestedatt--tools--agent_toolset_20260401--configs--bash--permission_policy--always_allow"></a>
### Nested Schema for `tools.agent_toolset_20260401.configs.bash.permission_policy.always_allow`


<a id="nestedatt--tools--agent_toolset_20260401--configs--bash--permission_policy--always_ask"></a>
### Nested Schema for `tools.agent_toolset_20260401.configs.bash.permission_policy.always_ask`


<a id="nestedatt--tools--agent_toolset_20260401--configs--bash--permission_policy--auto"></a>
### Nested Schema for `tools.agent_toolset_20260401.configs.bash.permission_policy.auto`




<a id="nestedatt--tools--agent_toolset_20260401--configs--edit"></a>
### Nested Schema for `tools.agent_toolset_20260401.configs.edit`

Optional:

- `enabled` (Boolean) Whether this tool is enabled and available to Claude. Overrides the `default_config` setting.
- `permission_policy` (Attributes) Permission policy for this tool. Controls whether tool calls are auto-approved or require confirmation. (see [below for nested schema](#nestedatt--tools--agent_toolset_20260401--configs--edit--permission_policy))

<a id="nestedatt--tools--agent_toolset_20260401--configs--edit--permission_policy"></a>
### Nested Schema for `tools.agent_toolset_20260401.configs.edit.permission_policy`

Optional:

- `always_allow` (Attributes) (see [below for nested schema](#nestedatt--tools--agent_toolset_20260401--configs--edit--permission_policy--always_allow))
- `always_ask` (Attributes) (see [below for nested schema](#nestedatt--tools--agent_toolset_20260401--configs--edit--permission_policy--always_ask))
- `auto` (Attributes) (see [below for nested schema](#nestedatt--tools--agent_toolset_20260401--configs--edit--permission_policy--auto))

<a id="nestedatt--tools--agent_toolset_20260401--configs--edit--permission_policy--always_allow"></a>
### Nested Schema for `tools.agent_toolset_20260401.configs.edit.permission_policy.always_allow`


<a id="nestedatt--tools--agent_toolset_20260401--configs--edit--permission_policy--always_ask"></a>
### Nested Schema for `tools.agent_toolset_20260401.configs.edit.permission_policy.always_ask`


<a id="nestedatt--tools--agent_toolset_20260401--configs--edit--permission_policy--auto"></a>
### Nested Schema for `tools.agent_toolset_20260401.configs.edit.permission_policy.auto`




<a id="nestedatt--tools--agent_toolset_20260401--configs--glob"></a>
### Nested Schema for `tools.agent_toolset_20260401.configs.glob`

Optional:

- `enabled` (Boolean) Whether this tool is enabled and available to Claude. Overrides the `default_config` setting.
- `permission_policy` (Attributes) Permission policy for this tool. Controls whether tool calls are auto-approved or require confirmation. (see [below for nested schema](#nestedatt--tools--agent_toolset_20260401--configs--glob--permission_policy))

<a id="nestedatt--tools--agent_toolset_20260401--configs--glob--permission_policy"></a>
### Nested Schema for `tools.agent_toolset_20260401.configs.glob.permission_policy`

Optional:

- `always_allow` (Attributes) (see [below for nested schema](#nestedatt--tools--agent_toolset_20260401--configs--glob--permission_policy--always_allow))
- `always_ask` (Attributes) (see [below for nested schema](#nestedatt--tools--agent_toolset_20260401--configs--glob--permission_policy--always_ask))
- `auto` (Attributes) (see [below for nested schema](#nestedatt--tools--agent_toolset_20260401--configs--glob--permission_policy--auto))

<a id="nestedatt--tools--agent_toolset_20260401--configs--glob--permission_policy--always_allow"></a>
### Nested Schema for `tools.agent_toolset_20260401.configs.glob.permission_policy.always_allow`


<a id="nestedatt--tools--agent_toolset_20260401--configs--glob--permission_policy--always_ask"></a>
### Nested Schema for `tools.agent_toolset_20260401.configs.glob.permission_policy.always_ask`


<a id="nestedatt--tools--agent_toolset_20260401--configs--glob--permission_policy--auto"></a>
### Nested Schema for `tools.agent_toolset_20260401.configs.glob.permission_policy.auto`




<a id="nestedatt--tools--agent_toolset_20260401--configs--grep"></a>
### Nested Schema for `tools.agent_toolset_20260401.configs.grep`

Optional:

- `enabled` (Boolean) Whether this tool is enabled and available to Claude. Overrides the `default_config` setting.
- `permission_policy` (Attributes) Permission policy for this tool. Controls whether tool calls are auto-approved or require confirmation. (see [below for nested schema](#nestedatt--tools--agent_toolset_20260401--configs--grep--permission_policy))

<a id="nestedatt--tools--agent_toolset_20260401--configs--grep--permission_policy"></a>
### Nested Schema for `tools.agent_toolset_20260401.configs.grep.permission_policy`

Optional:

- `always_allow` (Attributes) (see [below for nested schema](#nestedatt--tools--agent_toolset_20260401--configs--grep--permission_policy--always_allow))
- `always_ask` (Attributes) (see [below for nested schema](#nestedatt--tools--agent_toolset_20260401--configs--grep--permission_policy--always_ask))
- `auto` (Attributes) (see [below for nested schema](#nestedatt--tools--agent_toolset_20260401--configs--grep--permission_policy--auto))

<a id="nestedatt--tools--agent_toolset_20260401--configs--grep--permission_policy--always_allow"></a>
### Nested Schema for `tools.agent_toolset_20260401.configs.grep.permission_policy.always_allow`


<a id="nestedatt--tools--agent_toolset_20260401--configs--grep--permission_policy--always_ask"></a>
### Nested Schema for `tools.agent_toolset_20260401.configs.grep.permission_policy.always_ask`


<a id="nestedatt--tools--agent_toolset_20260401--configs--grep--permission_policy--auto"></a>
### Nested Schema for `tools.agent_toolset_20260401.configs.grep.permission_policy.auto`




<a id="nestedatt--tools--agent_toolset_20260401--configs--read"></a>
### Nested Schema for `tools.agent_toolset_20260401.configs.read`

Optional:

- `enabled` (Boolean) Whether this tool is enabled and available to Claude. Overrides the `default_config` setting.
- `permission_policy` (Attributes) Permission policy for this tool. Controls whether tool calls are auto-approved or require confirmation. (see [below for nested schema](#nestedatt--tools--agent_toolset_20260401--configs--read--permission_policy))

<a id="nestedatt--tools--agent_toolset_20260401--configs--read--permission_policy"></a>
### Nested Schema for `tools.agent_toolset_20260401.configs.read.permission_policy`

Optional:

- `always_allow` (Attributes) (see [below for nested schema](#nestedatt--tools--agent_toolset_20260401--configs--read--permission_policy--always_allow))
- `always_ask` (Attributes) (see [below for nested schema](#nestedatt--tools--agent_toolset_20260401--configs--read--permission_policy--always_ask))
- `auto` (Attributes) (see [below for nested schema](#nestedatt--tools--agent_toolset_20260401--configs--read--permission_policy--auto))

<a id="nestedatt--tools--agent_toolset_20260401--configs--read--permission_policy--always_allow"></a>
### Nested Schema for `tools.agent_toolset_20260401.configs.read.permission_policy.always_allow`


<a id="nestedatt--tools--agent_toolset_20260401--configs--read--permission_policy--always_ask"></a>
### Nested Schema for `tools.agent_toolset_20260401.configs.read.permission_policy.always_ask`


<a id="nestedatt--tools--agent_toolset_20260401--configs--read--permission_policy--auto"></a>
### Nested Schema for `tools.agent_toolset_20260401.configs.read.permission_policy.auto`




<a id="nestedatt--tools--agent_toolset_20260401--configs--web_fetch"></a>
### Nested Schema for `tools.agent_toolset_20260401.configs.web_fetch`

Optional:

- `allowed_domains` (List of String) Only fetch URLs whose host is one of these domains or a subdomain of one. Each entry is a plain hostname like `docs.example.com` (no scheme, port, or path). At most 64 entries; an empty list is rejected (omit the field instead). Cannot be combined with `blocked_domains`.
- `blocked_domains` (List of String) Never fetch URLs whose host is one of these domains or a subdomain of one. Each entry is a plain hostname like `ads.example.com` (no scheme, port, or path). At most 64 entries; an empty list is rejected (omit the field instead). Cannot be combined with `allowed_domains`.
- `enabled` (Boolean) Whether this tool is enabled and available to Claude. Overrides the `default_config` setting.
- `max_content_tokens` (Number) Maximum number of tokens of fetched text content to include in context per call. Does not apply to binary content such as PDFs.
- `permission_policy` (Attributes) Permission policy for this tool. Controls whether tool calls are auto-approved or require confirmation. (see [below for nested schema](#nestedatt--tools--agent_toolset_20260401--configs--web_fetch--permission_policy))
- `url_sources` (Attributes) Which sources contribute URLs the tool may fetch. Omit to allow every source. (see [below for nested schema](#nestedatt--tools--agent_toolset_20260401--configs--web_fetch--url_sources))

<a id="nestedatt--tools--agent_toolset_20260401--configs--web_fetch--permission_policy"></a>
### Nested Schema for `tools.agent_toolset_20260401.configs.web_fetch.permission_policy`

Optional:

- `always_allow` (Attributes) (see [below for nested schema](#nestedatt--tools--agent_toolset_20260401--configs--web_fetch--permission_policy--always_allow))
- `always_ask` (Attributes) (see [below for nested schema](#nestedatt--tools--agent_toolset_20260401--configs--web_fetch--permission_policy--always_ask))
- `auto` (Attributes) (see [below for nested schema](#nestedatt--tools--agent_toolset_20260401--configs--web_fetch--permission_policy--auto))

<a id="nestedatt--tools--agent_toolset_20260401--configs--web_fetch--permission_policy--always_allow"></a>
### Nested Schema for `tools.agent_toolset_20260401.configs.web_fetch.permission_policy.always_allow`


<a id="nestedatt--tools--agent_toolset_20260401--configs--web_fetch--permission_policy--always_ask"></a>
### Nested Schema for `tools.agent_toolset_20260401.configs.web_fetch.permission_policy.always_ask`


<a id="nestedatt--tools--agent_toolset_20260401--configs--web_fetch--permission_policy--auto"></a>
### Nested Schema for `tools.agent_toolset_20260401.configs.web_fetch.permission_policy.auto`



<a id="nestedatt--tools--agent_toolset_20260401--configs--web_fetch--url_sources"></a>
### Nested Schema for `tools.agent_toolset_20260401.configs.web_fetch.url_sources`

Optional:

- `client_tool_results` (Attributes) Which custom tools' results contribute URLs that may be fetched: `all` (the default), `none`, or an `only` or `except` list. Each name in a list must be a custom tool in the same `tools` array. (see [below for nested schema](#nestedatt--tools--agent_toolset_20260401--configs--web_fetch--url_sources--client_tool_results))
- `server_tool_results` (Attributes) Which of the `web_search` and `web_fetch` tools' results contribute URLs that may be fetched: `all` (the default), `none`, or an `only` or `except` list. Each name in a list must be `web_search` or `web_fetch`. (see [below for nested schema](#nestedatt--tools--agent_toolset_20260401--configs--web_fetch--url_sources--server_tool_results))
- `user_input` (Attributes) Whether URLs in the text of user messages may be fetched: `all` (the default) or `none`. (see [below for nested schema](#nestedatt--tools--agent_toolset_20260401--configs--web_fetch--url_sources--user_input))

<a id="nestedatt--tools--agent_toolset_20260401--configs--web_fetch--url_sources--client_tool_results"></a>
### Nested Schema for `tools.agent_toolset_20260401.configs.web_fetch.url_sources.client_tool_results`

Optional:

- `all` (Attributes) (see [below for nested schema](#nestedatt--tools--agent_toolset_20260401--configs--web_fetch--url_sources--client_tool_results--all))
- `except` (Attributes) (see [below for nested schema](#nestedatt--tools--agent_toolset_20260401--configs--web_fetch--url_sources--client_tool_results--except))
- `none` (Attributes) (see [below for nested schema](#nestedatt--tools--agent_toolset_20260401--configs--web_fetch--url_sources--client_tool_results--none))
- `only` (Attributes) (see [below for nested schema](#nestedatt--tools--agent_toolset_20260401--configs--web_fetch--url_sources--client_tool_results--only))

<a id="nestedatt--tools--agent_toolset_20260401--configs--web_fetch--url_sources--client_tool_results--all"></a>
### Nested Schema for `tools.agent_toolset_20260401.configs.web_fetch.url_sources.client_tool_results.all`


<a id="nestedatt--tools--agent_toolset_20260401--configs--web_fetch--url_sources--client_tool_results--except"></a>
### Nested Schema for `tools.agent_toolset_20260401.configs.web_fetch.url_sources.client_tool_results.except`

Optional:

- `tools` (Attributes List) The tools whose results do not contribute. Between 1 and 128 entries, each with a different name. An empty list is rejected; use `all` to include every tool's results. (see [below for nested schema](#nestedatt--tools--agent_toolset_20260401--configs--web_fetch--url_sources--client_tool_results--except--tools))

<a id="nestedatt--tools--agent_toolset_20260401--configs--web_fetch--url_sources--client_tool_results--except--tools"></a>
### Nested Schema for `tools.agent_toolset_20260401.configs.web_fetch.url_sources.client_tool_results.except.tools`

Required:

- `name` (String) Name of the tool. The comparison is exact and case-sensitive.



<a id="nestedatt--tools--agent_toolset_20260401--configs--web_fetch--url_sources--client_tool_results--none"></a>
### Nested Schema for `tools.agent_toolset_20260401.configs.web_fetch.url_sources.client_tool_results.none`


<a id="nestedatt--tools--agent_toolset_20260401--configs--web_fetch--url_sources--client_tool_results--only"></a>
### Nested Schema for `tools.agent_toolset_20260401.configs.web_fetch.url_sources.client_tool_results.only`

Optional:

- `tools` (Attributes List) The tools whose results contribute. Between 1 and 128 entries, each with a different name. An empty list is rejected; use `none` to exclude every tool's results. (see [below for nested schema](#nestedatt--tools--agent_toolset_20260401--configs--web_fetch--url_sources--client_tool_results--only--tools))

<a id="nestedatt--tools--agent_toolset_20260401--configs--web_fetch--url_sources--client_tool_results--only--tools"></a>
### Nested Schema for `tools.agent_toolset_20260401.configs.web_fetch.url_sources.client_tool_results.only.tools`

Required:

- `name` (String) Name of the tool. The comparison is exact and case-sensitive.




<a id="nestedatt--tools--agent_toolset_20260401--configs--web_fetch--url_sources--server_tool_results"></a>
### Nested Schema for `tools.agent_toolset_20260401.configs.web_fetch.url_sources.server_tool_results`

Optional:

- `all` (Attributes) (see [below for nested schema](#nestedatt--tools--agent_toolset_20260401--configs--web_fetch--url_sources--server_tool_results--all))
- `except` (Attributes) (see [below for nested schema](#nestedatt--tools--agent_toolset_20260401--configs--web_fetch--url_sources--server_tool_results--except))
- `none` (Attributes) (see [below for nested schema](#nestedatt--tools--agent_toolset_20260401--configs--web_fetch--url_sources--server_tool_results--none))
- `only` (Attributes) (see [below for nested schema](#nestedatt--tools--agent_toolset_20260401--configs--web_fetch--url_sources--server_tool_results--only))

<a id="nestedatt--tools--agent_toolset_20260401--configs--web_fetch--url_sources--server_tool_results--all"></a>
### Nested Schema for `tools.agent_toolset_20260401.configs.web_fetch.url_sources.server_tool_results.all`


<a id="nestedatt--tools--agent_toolset_20260401--configs--web_fetch--url_sources--server_tool_results--except"></a>
### Nested Schema for `tools.agent_toolset_20260401.configs.web_fetch.url_sources.server_tool_results.except`

Optional:

- `tools` (Attributes List) The tools whose results do not contribute. Between 1 and 128 entries, each with a different name. An empty list is rejected; use `all` to include every tool's results. (see [below for nested schema](#nestedatt--tools--agent_toolset_20260401--configs--web_fetch--url_sources--server_tool_results--except--tools))

<a id="nestedatt--tools--agent_toolset_20260401--configs--web_fetch--url_sources--server_tool_results--except--tools"></a>
### Nested Schema for `tools.agent_toolset_20260401.configs.web_fetch.url_sources.server_tool_results.except.tools`

Required:

- `name` (String) Name of the tool. The comparison is exact and case-sensitive.



<a id="nestedatt--tools--agent_toolset_20260401--configs--web_fetch--url_sources--server_tool_results--none"></a>
### Nested Schema for `tools.agent_toolset_20260401.configs.web_fetch.url_sources.server_tool_results.none`


<a id="nestedatt--tools--agent_toolset_20260401--configs--web_fetch--url_sources--server_tool_results--only"></a>
### Nested Schema for `tools.agent_toolset_20260401.configs.web_fetch.url_sources.server_tool_results.only`

Optional:

- `tools` (Attributes List) The tools whose results contribute. Between 1 and 128 entries, each with a different name. An empty list is rejected; use `none` to exclude every tool's results. (see [below for nested schema](#nestedatt--tools--agent_toolset_20260401--configs--web_fetch--url_sources--server_tool_results--only--tools))

<a id="nestedatt--tools--agent_toolset_20260401--configs--web_fetch--url_sources--server_tool_results--only--tools"></a>
### Nested Schema for `tools.agent_toolset_20260401.configs.web_fetch.url_sources.server_tool_results.only.tools`

Required:

- `name` (String) Name of the tool. Matched exactly, so the comparison is case-sensitive.
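
A minimal sketch contrasting `only` and `except`, written as `locals` in the shape that `server_tool_results` takes. The local names are hypothetical, and each tool name in a list must be `web_search` or `web_fetch`. `web_fetch` and `web_search` are not supported on Amazon Bedrock: a `configs` entry that names either fails with a 400 error.

```terraform
locals {
  # Hypothetical name. Only results from the listed tools contribute.
  results_from_search_only = {
    only = {
      tools = [{ name = "web_search" }] # case-sensitive
    }
  }

  # Hypothetical name. Results from every tool except the listed ones contribute.
  results_except_search = {
    except = {
      tools = [{ name = "web_search" }] # case-sensitive
    }
  }
}
```

Because an empty `tools` list is rejected, the two extremes are written as `{ all = {} }` and `{ none = {} }` instead.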




<a id="nestedatt--tools--agent_toolset_20260401--configs--web_fetch--url_sources--user_input"></a>
### Nested Schema for `tools.agent_toolset_20260401.configs.web_fetch.url_sources.user_input`

Optional:

- `all` (Attributes) (see [below for nested schema](#nestedatt--tools--agent_toolset_20260401--configs--web_fetch--url_sources--user_input--all))
- `none` (Attributes) (see [below for nested schema](#nestedatt--tools--agent_toolset_20260401--configs--web_fetch--url_sources--user_input--none))
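
Neither `all` nor `none` has nested attributes, so each is presumably selected with an empty object. A minimal sketch of a `url_sources` value, assuming one option is set per source; the local name is hypothetical. `web_fetch` is not supported on Amazon Bedrock, where a `configs` entry that names it fails with a 400 error, so the value is for `anthropic_beta_agent`, which has the same `url_sources` schema.

```terraform
locals {
  # Hypothetical name. Intended as the value of web_fetch.url_sources on anthropic_beta_agent.
  url_sources = {
    user_input          = { all = {} }  # select "all" for user input
    server_tool_results = { none = {} } # no server tool's results contribute
  }
}
```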

<a id="nestedatt--tools--agent_toolset_20260401--configs--web_fetch--url_sources--user_input--all"></a>
### Nested Schema for `tools.agent_toolset_20260401.configs.web_fetch.url_sources.user_input.all`


<a id="nestedatt--tools--agent_toolset_20260401--configs--web_fetch--url_sources--user_input--none"></a>
### Nested Schema for `tools.agent_toolset_20260401.configs.web_fetch.url_sources.user_input.none`





<a id="nestedatt--tools--agent_toolset_20260401--configs--web_search"></a>
### Nested Schema for `tools.agent_toolset_20260401.configs.web_search`

Optional:

- `allowed_domains` (List of String) Only return search results whose host is one of these domains or a subdomain of one. Each entry is a plain hostname like `docs.example.com` (no scheme or port; an optional path suffix is accepted). At most 64 entries; an empty list is rejected (omit the field instead). Cannot be combined with `blocked_domains`.
- `blocked_domains` (List of String) Never return search results whose host is one of these domains or a subdomain of one. Each entry is a plain hostname like `ads.example.com` (no scheme or port; an optional path suffix is accepted). At most 64 entries; an empty list is rejected (omit the field instead). Cannot be combined with `allowed_domains`.
- `enabled` (Boolean) Whether this tool is enabled and available to Claude. Overrides the `default_config` setting.
- `permission_policy` (Attributes) Permission policy for this tool. Controls whether tool calls are auto-approved or require confirmation. (see [below for nested schema](#nestedatt--tools--agent_toolset_20260401--configs--web_search--permission_policy))
- `user_location` (Attributes) Approximate user location for search result localization. (see [below for nested schema](#nestedatt--tools--agent_toolset_20260401--configs--web_search--user_location))
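
A minimal sketch of a `web_search` value that limits results to an allowlist, asks before each call, and localizes results. `web_search` is not supported on Amazon Bedrock: a `configs` entry that names it fails with a 400 error, so this value is for an `anthropic_beta_agent`, not an `anthropic_beta_bedrock_agent`. The local name, domains, and location are illustrative assumptions.

```terraform
locals {
  # Hypothetical name. Intended as the value of the web_search config of an anthropic_beta_agent.
  web_search = {
    enabled = true

    # Plain hostnames (illustrative): no scheme or port, subdomains also match.
    # blocked_domains is omitted because the two cannot be combined.
    allowed_domains = ["docs.example.com", "example.org"]

    # Require confirmation for each search call.
    permission_policy = { always_ask = {} }

    # Illustrative location used to localize results.
    user_location = {
      city     = "San Francisco"
      region   = "California"
      country  = "US" # two-letter, uppercase
      timezone = "America/Los_Angeles"
    }
  }
}
```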

<a id="nestedatt--tools--agent_toolset_20260401--configs--web_search--permission_policy"></a>
### Nested Schema for `tools.agent_toolset_20260401.configs.web_search.permission_policy`

Optional:

- `always_allow` (Attributes) (see [below for nested schema](#nestedatt--tools--agent_toolset_20260401--configs--web_search--permission_policy--always_allow))
- `always_ask` (Attributes) (see [below for nested schema](#nestedatt--tools--agent_toolset_20260401--configs--web_search--permission_policy--always_ask))
- `auto` (Attributes) (see [below for nested schema](#nestedatt--tools--agent_toolset_20260401--configs--web_search--permission_policy--auto))

<a id="nestedatt--tools--agent_toolset_20260401--configs--web_search--permission_policy--always_allow"></a>
### Nested Schema for `tools.agent_toolset_20260401.configs.web_search.permission_policy.always_allow`


<a id="nestedatt--tools--agent_toolset_20260401--configs--web_search--permission_policy--always_ask"></a>
### Nested Schema for `tools.agent_toolset_20260401.configs.web_search.permission_policy.always_ask`


<a id="nestedatt--tools--agent_toolset_20260401--configs--web_search--permission_policy--auto"></a>
### Nested Schema for `tools.agent_toolset_20260401.configs.web_search.permission_policy.auto`



<a id="nestedatt--tools--agent_toolset_20260401--configs--web_search--user_location"></a>
### Nested Schema for `tools.agent_toolset_20260401.configs.web_search.user_location`

Optional:

- `city` (String) City name.
- `country` (String) Two-letter ISO 3166-1 alpha-2 country code, in uppercase.
- `region` (String) Region or state name.
- `timezone` (String) IANA timezone identifier, e.g. `America/Los_Angeles`.



<a id="nestedatt--tools--agent_toolset_20260401--configs--write"></a>
### Nested Schema for `tools.agent_toolset_20260401.configs.write`

Optional:

- `enabled` (Boolean) Whether this tool is enabled and available to Claude. Overrides the `default_config` setting.
- `permission_policy` (Attributes) Permission policy for this tool. Controls whether tool calls are auto-approved or require confirmation. (see [below for nested schema](#nestedatt--tools--agent_toolset_20260401--configs--write--permission_policy))

<a id="nestedatt--tools--agent_toolset_20260401--configs--write--permission_policy"></a>
### Nested Schema for `tools.agent_toolset_20260401.configs.write.permission_policy`

Optional:

- `always_allow` (Attributes) (see [below for nested schema](#nestedatt--tools--agent_toolset_20260401--configs--write--permission_policy--always_allow))
- `always_ask` (Attributes) (see [below for nested schema](#nestedatt--tools--agent_toolset_20260401--configs--write--permission_policy--always_ask))
- `auto` (Attributes) (see [below for nested schema](#nestedatt--tools--agent_toolset_20260401--configs--write--permission_policy--auto))

<a id="nestedatt--tools--agent_toolset_20260401--configs--write--permission_policy--always_allow"></a>
### Nested Schema for `tools.agent_toolset_20260401.configs.write.permission_policy.always_allow`


<a id="nestedatt--tools--agent_toolset_20260401--configs--write--permission_policy--always_ask"></a>
### Nested Schema for `tools.agent_toolset_20260401.configs.write.permission_policy.always_ask`


<a id="nestedatt--tools--agent_toolset_20260401--configs--write--permission_policy--auto"></a>
### Nested Schema for `tools.agent_toolset_20260401.configs.write.permission_policy.auto`





<a id="nestedatt--tools--agent_toolset_20260401--default_config"></a>
### Nested Schema for `tools.agent_toolset_20260401.default_config`

Optional:

- `enabled` (Boolean) Whether tools are enabled and available to Claude by default. Defaults to `true`.
Removing this attribute from the configuration keeps the current value, but editing or moving the list entry can reset it.
- `permission_policy` (Attributes) Default permission policy for tools. Controls whether tool calls are auto-approved or require confirmation. (see [below for nested schema](#nestedatt--tools--agent_toolset_20260401--default_config--permission_policy))
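
A minimal sketch of an agent whose toolset requires confirmation by default, assuming `default_config` is set as a single object. The resource label and agent name are hypothetical; the role ARN and model ID reuse the placeholders from the Example Usage section.

```terraform
# Hypothetical resource label and agent name.
resource "anthropic_beta_bedrock_agent" "cautious" {
  execution_identity = {
    aws_role = { role_arn = "arn:aws:iam::111122223333:role/ExampleAgentRole" }
  }
  model = { id = "us.anthropic.claude-sonnet-5-5" }
  name  = "Cautious Agent"

  tools = [{
    agent_toolset_20260401 = {
      # Assumed to be a single object rather than a list.
      default_config = {
        enabled           = true
        permission_policy = { always_ask = {} } # confirm each tool call
      }
    }
  }]
}
```

Setting `enabled` explicitly, even to its default, keeps the intended value in the configuration rather than relying on a previously applied one.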

<a id="nestedatt--tools--agent_toolset_20260401--default_config--permission_policy"></a>
### Nested Schema for `tools.agent_toolset_20260401.default_config.permission_policy`

Optional:

- `always_allow` (Attributes) (see [below for nested schema](#nestedatt--tools--agent_toolset_20260401--default_config--permission_policy--always_allow))
- `always_ask` (Attributes) (see [below for nested schema](#nestedatt--tools--agent_toolset_20260401--default_config--permission_policy--always_ask))
- `auto` (Attributes) (see [below for nested schema](#nestedatt--tools--agent_toolset_20260401--default_config--permission_policy--auto))

<a id="nestedatt--tools--agent_toolset_20260401--default_config--permission_policy--always_allow"></a>
### Nested Schema for `tools.agent_toolset_20260401.default_config.permission_policy.always_allow`


<a id="nestedatt--tools--agent_toolset_20260401--default_config--permission_policy--always_ask"></a>
### Nested Schema for `tools.agent_toolset_20260401.default_config.permission_policy.always_ask`


<a id="nestedatt--tools--agent_toolset_20260401--default_config--permission_policy--auto"></a>
### Nested Schema for `tools.agent_toolset_20260401.default_config.permission_policy.auto`





<a id="nestedatt--tools--custom"></a>
### Nested Schema for `tools.custom`

Optional:

- `description` (String) Description of what the tool does, shown to the agent to help it decide when to use the tool.
- `input_schema` (String) JSON Schema defining the expected input parameters for the tool.
- `name` (String) Unique name for the tool. 1-128 characters; letters, digits, underscores, and hyphens.
- `permission_policy` (Attributes) Permission policy for this tool, evaluated by the server for each call. The decision appears in `evaluated_permission` on the call's `agent.custom_tool_use` event. On allow, the client runs the tool and sends `user.custom_tool_result`. On ask, the client first answers with `user.tool_confirmation` naming the event ID; if it allowed the call, it then runs the tool and sends `user.custom_tool_result` for the same ID. On deny, the client does not run the tool: the server closes the call with an error result, any result the client sends for that ID has no effect, and the agent continues. Defaults to `always_allow`.
Removing this attribute resets it to the default, except on Amazon Bedrock, where removing it keeps the current value but editing or moving the list entry can reset it. (see [below for nested schema](#nestedatt--tools--custom--permission_policy))
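
Because `input_schema` is a string, one convenient way to write it is with Terraform's `jsonencode` function. A minimal sketch; the resource label, agent name, tool name `lookup_order`, and its `order_id` parameter are hypothetical.

```terraform
# Hypothetical resource label and agent name.
resource "anthropic_beta_bedrock_agent" "with_custom_tool" {
  execution_identity = {
    aws_role = { role_arn = "arn:aws:iam::111122223333:role/ExampleAgentRole" }
  }
  model = { id = "us.anthropic.claude-sonnet-5-5" }
  name  = "Order Agent"

  tools = [{
    custom = {
      name        = "lookup_order" # hypothetical tool, run by your client
      description = "Look up an order's status by its ID."

      # jsonencode turns the HCL object into the JSON Schema string.
      input_schema = jsonencode({
        type = "object"
        properties = {
          order_id = { type = "string" } # hypothetical parameter
        }
        required = ["order_id"]
      })

      # The client confirms each call before running the tool.
      permission_policy = { always_ask = {} }
    }
  }]
}
```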

<a id="nestedatt--tools--custom--permission_policy"></a>
### Nested Schema for `tools.custom.permission_policy`

Optional:

- `always_allow` (Attributes) (see [below for nested schema](#nestedatt--tools--custom--permission_policy--always_allow))
- `always_ask` (Attributes) (see [below for nested schema](#nestedatt--tools--custom--permission_policy--always_ask))
- `auto` (Attributes) (see [below for nested schema](#nestedatt--tools--custom--permission_policy--auto))

<a id="nestedatt--tools--custom--permission_policy--always_allow"></a>
### Nested Schema for `tools.custom.permission_policy.always_allow`


<a id="nestedatt--tools--custom--permission_policy--always_ask"></a>
### Nested Schema for `tools.custom.permission_policy.always_ask`


<a id="nestedatt--tools--custom--permission_policy--auto"></a>
### Nested Schema for `tools.custom.permission_policy.auto`




<a id="nestedatt--tools--mcp_toolset"></a>
### Nested Schema for `tools.mcp_toolset`

Optional:

- `configs` (Attributes List) Per-tool configuration overrides. (see [below for nested schema](#nestedatt--tools--mcp_toolset--configs))
- `default_config` (Attributes) Default configuration for all tools from this server. (see [below for nested schema](#nestedatt--tools--mcp_toolset--default_config))
- `mcp_server_name` (String) Name of the MCP server. Must match a server name from the `mcp_servers` array. 1-255 characters.
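
Since per-tool `configs` override `default_config`, the two can be combined into an allowlist. A minimal sketch of one `tools` entry; the local name, server name `docs`, and tool name `search_pages` are hypothetical, and a matching `mcp_servers` entry is assumed to exist on the agent.

```terraform
locals {
  # Hypothetical name. Intended as one element of the agent's tools list.
  docs_mcp_tool = {
    mcp_toolset = {
      mcp_server_name = "docs" # hypothetical, must match an mcp_servers name

      # Disable every tool from this server by default.
      default_config = { enabled = false }

      # Re-enable a single tool and auto-approve its calls.
      configs = [{
        name              = "search_pages" # hypothetical MCP tool name
        enabled           = true
        permission_policy = { always_allow = {} }
      }]
    }
  }
}
```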

<a id="nestedatt--tools--mcp_toolset--configs"></a>
### Nested Schema for `tools.mcp_toolset.configs`

Required:

- `name` (String) Name of the MCP tool to configure. 1-128 characters.

Optional:

- `enabled` (Boolean) Whether this tool is enabled. Overrides the `default_config` setting.
- `permission_policy` (Attributes) Permission policy for this tool. Overrides the `default_config` setting. (see [below for nested schema](#nestedatt--tools--mcp_toolset--configs--permission_policy))

<a id="nestedatt--tools--mcp_toolset--configs--permission_policy"></a>
### Nested Schema for `tools.mcp_toolset.configs.permission_policy`

Optional:

- `always_allow` (Attributes) (see [below for nested schema](#nestedatt--tools--mcp_toolset--configs--permission_policy--always_allow))
- `always_ask` (Attributes) (see [below for nested schema](#nestedatt--tools--mcp_toolset--configs--permission_policy--always_ask))
- `auto` (Attributes) (see [below for nested schema](#nestedatt--tools--mcp_toolset--configs--permission_policy--auto))

<a id="nestedatt--tools--mcp_toolset--configs--permission_policy--always_allow"></a>
### Nested Schema for `tools.mcp_toolset.configs.permission_policy.always_allow`


<a id="nestedatt--tools--mcp_toolset--configs--permission_policy--always_ask"></a>
### Nested Schema for `tools.mcp_toolset.configs.permission_policy.always_ask`


<a id="nestedatt--tools--mcp_toolset--configs--permission_policy--auto"></a>
### Nested Schema for `tools.mcp_toolset.configs.permission_policy.auto`




<a id="nestedatt--tools--mcp_toolset--default_config"></a>
### Nested Schema for `tools.mcp_toolset.default_config`

Optional:

- `enabled` (Boolean) Whether tools are enabled by default. Defaults to `true`.
Removing this attribute from the configuration keeps the current value, but editing or moving the list entry can reset it.
- `permission_policy` (Attributes) Default permission policy for tools from this server. (see [below for nested schema](#nestedatt--tools--mcp_toolset--default_config--permission_policy))

<a id="nestedatt--tools--mcp_toolset--default_config--permission_policy"></a>
### Nested Schema for `tools.mcp_toolset.default_config.permission_policy`

Optional:

- `always_allow` (Attributes) (see [below for nested schema](#nestedatt--tools--mcp_toolset--default_config--permission_policy--always_allow))
- `always_ask` (Attributes) (see [below for nested schema](#nestedatt--tools--mcp_toolset--default_config--permission_policy--always_ask))
- `auto` (Attributes) (see [below for nested schema](#nestedatt--tools--mcp_toolset--default_config--permission_policy--auto))

<a id="nestedatt--tools--mcp_toolset--default_config--permission_policy--always_allow"></a>
### Nested Schema for `tools.mcp_toolset.default_config.permission_policy.always_allow`


<a id="nestedatt--tools--mcp_toolset--default_config--permission_policy--always_ask"></a>
### Nested Schema for `tools.mcp_toolset.default_config.permission_policy.always_ask`


<a id="nestedatt--tools--mcp_toolset--default_config--permission_policy--auto"></a>
### Nested Schema for `tools.mcp_toolset.default_config.permission_policy.auto`





<a id="nestedatt--tools--memory_toolset_20261030"></a>
### Nested Schema for `tools.memory_toolset_20261030`

Optional:

- `configs` (Attributes List) Per-tool configuration overrides. A null value is treated as an empty list. (see [below for nested schema](#nestedatt--tools--memory_toolset_20261030--configs))
- `default_config` (Attributes) Default configuration applied to all tools in this set. By default, `enabled` is `true` and `permission_policy` is `always_allow`.
Removing this attribute from the configuration keeps the current value, but editing or moving the list entry can reset it. (see [below for nested schema](#nestedatt--tools--memory_toolset_20261030--default_config))

<a id="nestedatt--tools--memory_toolset_20261030--configs"></a>
### Nested Schema for `tools.memory_toolset_20261030.configs`

Required:

- `name` (String) The memory tool this entry configures. At most one entry per tool.
Available values: "memory_list", "memory_read", "memory_search", "memory_write", "memory_str_replace", "memory_append", "memory_delete".

Optional:

- `enabled` (Boolean) Whether this tool is enabled and available to Claude. Overrides the `default_config` setting.
- `permission_policy` (Attributes) Permission policy for this tool. Overrides the `default_config` setting. (see [below for nested schema](#nestedatt--tools--memory_toolset_20261030--configs--permission_policy))
- `type` (String) If set, must equal `name`.
Available values: "memory_list", "memory_read", "memory_search", "memory_write", "memory_str_replace", "memory_append", "memory_delete".
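
A minimal sketch that keeps the toolset defaults for most memory tools but overrides two of them. The resource label and agent name are hypothetical, and the choice of tools to restrict is illustrative.

```terraform
# Hypothetical resource label and agent name.
resource "anthropic_beta_bedrock_agent" "with_memory" {
  execution_identity = {
    aws_role = { role_arn = "arn:aws:iam::111122223333:role/ExampleAgentRole" }
  }
  model = { id = "us.anthropic.claude-sonnet-5-5" }
  name  = "Memory Agent"

  tools = [{
    memory_toolset_20261030 = {
      # At most one entry per tool; unlisted tools follow default_config.
      configs = [
        {
          name              = "memory_write"
          permission_policy = { always_ask = {} } # confirm before writing
        },
        {
          name    = "memory_delete"
          enabled = false # not available to the agent
        },
      ]
    }
  }]
}
```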

<a id="nestedatt--tools--memory_toolset_20261030--configs--permission_policy"></a>
### Nested Schema for `tools.memory_toolset_20261030.configs.permission_policy`

Optional:

- `always_allow` (Attributes) (see [below for nested schema](#nestedatt--tools--memory_toolset_20261030--configs--permission_policy--always_allow))
- `always_ask` (Attributes) (see [below for nested schema](#nestedatt--tools--memory_toolset_20261030--configs--permission_policy--always_ask))
- `auto` (Attributes) (see [below for nested schema](#nestedatt--tools--memory_toolset_20261030--configs--permission_policy--auto))

<a id="nestedatt--tools--memory_toolset_20261030--configs--permission_policy--always_allow"></a>
### Nested Schema for `tools.memory_toolset_20261030.configs.permission_policy.always_allow`


<a id="nestedatt--tools--memory_toolset_20261030--configs--permission_policy--always_ask"></a>
### Nested Schema for `tools.memory_toolset_20261030.configs.permission_policy.always_ask`


<a id="nestedatt--tools--memory_toolset_20261030--configs--permission_policy--auto"></a>
### Nested Schema for `tools.memory_toolset_20261030.configs.permission_policy.auto`




<a id="nestedatt--tools--memory_toolset_20261030--default_config"></a>
### Nested Schema for `tools.memory_toolset_20261030.default_config`

Optional:

- `enabled` (Boolean) Whether tools are enabled and available to Claude by default. Defaults to `true`.
Removing this attribute from the configuration keeps the current value, but editing or moving the list entry can reset it.
- `permission_policy` (Attributes) Default permission policy for tools. Controls whether tool calls are auto-approved or require confirmation. (see [below for nested schema](#nestedatt--tools--memory_toolset_20261030--default_config--permission_policy))

<a id="nestedatt--tools--memory_toolset_20261030--default_config--permission_policy"></a>
### Nested Schema for `tools.memory_toolset_20261030.default_config.permission_policy`

Optional:

- `always_allow` (Attributes) (see [below for nested schema](#nestedatt--tools--memory_toolset_20261030--default_config--permission_policy--always_allow))
- `always_ask` (Attributes) (see [below for nested schema](#nestedatt--tools--memory_toolset_20261030--default_config--permission_policy--always_ask))
- `auto` (Attributes) (see [below for nested schema](#nestedatt--tools--memory_toolset_20261030--default_config--permission_policy--auto))

<a id="nestedatt--tools--memory_toolset_20261030--default_config--permission_policy--always_allow"></a>
### Nested Schema for `tools.memory_toolset_20261030.default_config.permission_policy.always_allow`


<a id="nestedatt--tools--memory_toolset_20261030--default_config--permission_policy--always_ask"></a>
### Nested Schema for `tools.memory_toolset_20261030.default_config.permission_policy.always_ask`


<a id="nestedatt--tools--memory_toolset_20261030--default_config--permission_policy--auto"></a>
### Nested Schema for `tools.memory_toolset_20261030.default_config.permission_policy.auto`






<a id="nestedatt--created_by"></a>
### Nested Schema for `created_by`

Read-Only:

- `iam_user_actor` (Attributes) (see [below for nested schema](#nestedatt--created_by--iam_user_actor))
- `person_actor` (Attributes) (see [below for nested schema](#nestedatt--created_by--person_actor))
- `role_actor` (Attributes) (see [below for nested schema](#nestedatt--created_by--role_actor))
- `root_user_actor` (Attributes) (see [below for nested schema](#nestedatt--created_by--root_user_actor))
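
A minimal sketch for reading the creator's ARN. It refers to the resource from the Example Usage section; the output name is hypothetical.

```terraform
# Hypothetical output name.
output "agent_creator_arn" {
  # try() returns the first expression that evaluates without error.
  value = try(
    anthropic_beta_bedrock_agent.example_beta_bedrock_agent.created_by.role_actor.arn,
    anthropic_beta_bedrock_agent.example_beta_bedrock_agent.created_by.iam_user_actor.arn,
    anthropic_beta_bedrock_agent.example_beta_bedrock_agent.created_by.root_user_actor.arn,
    null, # person_actor has no arn attribute
  )
}
```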

<a id="nestedatt--created_by--iam_user_actor"></a>
### Nested Schema for `created_by.iam_user_actor`

Read-Only:

- `arn` (String) The IAM user's ARN at the time of the request. Renaming the user changes its ARN but not its ID.
- `iam_user_id` (String) The IAM user's unique ID.


<a id="nestedatt--created_by--person_actor"></a>
### Nested Schema for `created_by.person_actor`

Read-Only:

- `issuer` (String) The person's identity provider.
- `subject` (String) The person's subject at that identity provider.


<a id="nestedatt--created_by--role_actor"></a>
### Nested Schema for `created_by.role_actor`

Read-Only:

- `arn` (String) The IAM role's ARN.
- `role_id` (String) The IAM role's unique ID.


<a id="nestedatt--created_by--root_user_actor"></a>
### Nested Schema for `created_by.root_user_actor`

Read-Only:

- `arn` (String) The root user's ARN.

## Import

Import is supported with the [`terraform import` command](https://developer.hashicorp.com/terraform/cli/commands/import), for example:

```shell
terraform import anthropic_beta_bedrock_agent.example_beta_bedrock_agent '<agent_id>'
```
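
In Terraform v1.5.0 and later, an `import` block is a declarative alternative. A minimal sketch, assuming it accepts the same ID as the command and that the matching `resource` block already exists in the configuration.

```terraform
import {
  to = anthropic_beta_bedrock_agent.example_beta_bedrock_agent
  id = "<agent_id>" # placeholder; assumed to be the same ID the CLI command takes
}
```

With this form, the import shows up in `terraform plan` before it is applied.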
