---
# generated by https://github.com/hashicorp/terraform-plugin-docs
page_title: "anthropic_beta_bedrock_memory Resource - Anthropic"
subcategory: ""
description: |-
  A text document at a path inside a memory store.
  content is null when the response uses view=basic. content_size_bytes and content_sha256 are always set, so you can detect changes without fetching the content. To retrieve, update, or delete a memory, pass its ID, which stays the same when its path changes.
  See the memory guide (https://platform.claude.com/docs/en/managed-agents/memory#view-and-edit-memories) to learn more about working with memories.
---

# anthropic_beta_bedrock_memory (Resource)

A text document at a path inside a memory store.

`content` is `null` when the response uses `view=basic`. `content_size_bytes` and `content_sha256` are always set, so you can detect changes without fetching the content. To retrieve, update, or delete a memory, pass its ID, which stays the same when its path changes.

See the [memory guide](https://platform.claude.com/docs/en/managed-agents/memory#view-and-edit-memories) to learn more about working with memories.

## Example Usage

```terraform
# Assumes the referenced memory store is defined elsewhere in the configuration.
resource "anthropic_beta_bedrock_memory" "example_beta_bedrock_memory" {
  memory_store_id = anthropic_beta_bedrock_memory_store.example_beta_bedrock_memory_store.id
  content         = "Prefers short answers, with dates in ISO 8601 format."
  path            = "/preferences/formatting.md"
}
```

<!-- schema generated by tfplugindocs -->
## Schema

### Required

- `content` (String) The UTF-8 text content of the new memory. Pass `""` to create an empty memory.

The maximum size is 100 kB (102,400 bytes).
- `memory_store_id` (String) The ID of the memory store to create the memory in (`memstore_...`).
Cannot be updated in place: changing it replaces (destroys and re-creates) the resource.
- `path` (String) The path of the new memory, such as `/projects/foo/notes.md`. Paths are case-sensitive.

A path starts with `/` and has 1 to 20 segments. A segment can't be empty and can't be `.` or `..`. A path can't contain control characters, format characters, or the line and paragraph separators U+2028 and U+2029. It must be in Unicode Normalization Form C and at most 1,024 bytes long.
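
Some of the `path` rules can be checked at plan time, before any request reaches the API. The following is a minimal sketch, assuming Terraform 1.3 or later (for `startswith`). The variable names and the resource label are hypothetical.

```terraform
# Hypothetical input: the ID of an existing memory store (memstore_...).
variable "memory_store_id" {
  type = string
}

# Hypothetical input: the path of the memory.
variable "memory_path" {
  type    = string
  default = "/projects/foo/notes.md"

  validation {
    condition     = startswith(var.memory_path, "/")
    error_message = "The path must start with a slash."
  }

  # Drop the leading slash, then count the remaining segments.
  validation {
    condition     = length(split("/", trimprefix(var.memory_path, "/"))) <= 20
    error_message = "The path can have at most 20 segments."
  }

  # Reject empty, "." and ".." segments. This also rejects "/" and trailing slashes.
  validation {
    condition = alltrue([
      for segment in split("/", trimprefix(var.memory_path, "/")) :
      !contains(["", ".", ".."], segment)
    ])
    error_message = "Path segments can't be empty, a single dot, or two dots."
  }
}

resource "anthropic_beta_bedrock_memory" "notes" {
  memory_store_id = var.memory_store_id
  path            = var.memory_path
  content         = "" # Creates an empty memory.
}
```

The sketch covers only the leading slash and the segment rules. It leaves the character rules and the byte limits to the API, because Terraform's `length` function counts characters rather than bytes.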

### Optional

- `betas` (List of String) Values to send in the `anthropic-beta` header, in addition to `managed-agents-2026-04-01` (always sent) and the provider's `betas`. Changing only this list updates the resource in place. If the API stops accepting a value, correct the list and run `terraform apply -refresh=false`.
- `precondition` (Attributes) The condition that the memory must meet for the update to apply. Omit it to update unconditionally.

  If the condition fails, the request fails with HTTP status 409. (see [below for nested schema](#nestedatt--precondition))
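
One way to keep `betas` easy to correct is to read the list from a variable. This is a minimal sketch: the variable names and the resource label are hypothetical, and the list defaults to empty because the values you need depend on the features you use.

```terraform
# Hypothetical input: the ID of an existing memory store (memstore_...).
variable "memory_store_id" {
  type = string
}

# Hypothetical input: extra anthropic-beta header values for this resource.
# managed-agents-2026-04-01 is always sent, so it doesn't need to be listed.
variable "extra_betas" {
  type    = list(string)
  default = []
}

resource "anthropic_beta_bedrock_memory" "formatting" {
  memory_store_id = var.memory_store_id
  path            = "/preferences/formatting.md"
  content         = "Prefers short answers, with dates in ISO 8601 format."

  # Sent in addition to the provider's own betas list.
  betas = var.extra_betas
}
```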

### Read-Only

- `content_sha256` (String) The lowercase hex SHA-256 digest (64 characters) of the UTF-8 `content` bytes. The server applies no normalization, so clients can compute the same hash locally, either to check for stale content or to use as the value of a `content_sha256` precondition on update. It is set regardless of `view`.
- `content_size_bytes` (Number) The size of the memory's `content` in UTF-8 bytes. It is set regardless of `view`.
- `created_at` (String) When this memory was created, in RFC 3339 format.
- `id` (String) The unique ID of the memory (`mem_...`). It stays the same when the memory's path changes.

  To retrieve, update, or delete the memory, pass this ID.
- `memory_version_id` (String) The ID of the memory version that holds the memory's current content (`memver_...`).

  Memory versions don't have a flag that marks the latest one. To find the current version, compare version IDs with this field.

  See the [memory guide](https://platform.claude.com/docs/en/managed-agents/memory#audit-memory-changes) to learn more about memory versions.
- `updated_at` (String) When the memory was last changed, in RFC 3339 format.

  To find out who made the change, look at `created_by` on the memory version that `memory_version_id` references.
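
A staleness check can compare `content_sha256` with a digest computed by Terraform's `sha256` function, which hashes the UTF-8 bytes of a string and returns lowercase hex. This is a minimal sketch. The variable, local, output, and resource names are hypothetical.

```terraform
# Hypothetical input: the ID of an existing memory store (memstore_...).
variable "memory_store_id" {
  type = string
}

# Hypothetical local: the content this configuration expects the memory to hold.
locals {
  formatting_content = "Prefers short answers, with dates in ISO 8601 format."
}

resource "anthropic_beta_bedrock_memory" "formatting" {
  memory_store_id = var.memory_store_id
  path            = "/preferences/formatting.md"
  content         = local.formatting_content
}

# True when the digest in state matches the configured content.
output "formatting_is_current" {
  value = anthropic_beta_bedrock_memory.formatting.content_sha256 == sha256(local.formatting_content)
}

# The version to look up when auditing who made the latest change.
output "formatting_version_id" {
  value = anthropic_beta_bedrock_memory.formatting.memory_version_id
}
```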

<a id="nestedatt--precondition"></a>
### Nested Schema for `precondition`

Required:

- `content_sha256` (Attributes) A condition on the digest of the stored memory's content. (see [below for nested schema](#nestedatt--precondition--content_sha256))

<a id="nestedatt--precondition--content_sha256"></a>
### Nested Schema for `precondition.content_sha256`

Optional:

- `content_sha256` (String) The expected `content_sha256` of the stored memory (64 lowercase hexadecimal characters), typically the value returned by a prior read or list call. Because the server applies no content normalization, clients can also compute it locally as the SHA-256 digest of the UTF-8 content bytes.
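
The nested schema uses the name `content_sha256` at two levels: once for the condition and once for the expected digest. The following minimal sketch shows that shape for an update to an existing memory. The variable names, the resource label, and the new content are hypothetical.

```terraform
# Hypothetical input: the ID of an existing memory store (memstore_...).
variable "memory_store_id" {
  type = string
}

# Hypothetical input: the digest of the content stored before this update.
variable "expected_sha256" {
  type = string

  validation {
    condition     = can(regex("^[0-9a-f]{64}$", var.expected_sha256))
    error_message = "The digest must be 64 lowercase hexadecimal characters."
  }
}

resource "anthropic_beta_bedrock_memory" "formatting" {
  memory_store_id = var.memory_store_id
  path            = "/preferences/formatting.md"
  content         = "Prefers detailed answers, with dates in ISO 8601 format."

  # The update fails with HTTP status 409 if the stored digest differs.
  precondition = {
    content_sha256 = {
      content_sha256 = var.expected_sha256
    }
  }
}
```

The digest comes from a variable because a resource's arguments can't refer to the same resource's attributes. A successful content update changes the stored digest, so supply the new value before the next update.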

## Import

Import an existing memory with the [`terraform import` command](https://developer.hashicorp.com/terraform/cli/commands/import). The import ID is the memory store ID and the memory ID, separated by `/`:

```shell
terraform import anthropic_beta_bedrock_memory.example_beta_bedrock_memory '<memory_store_id>/<memory_id>'
```
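
In Terraform 1.5 or later, an `import` block can express the same import in configuration. This is a minimal sketch, assuming the block accepts the same ID format as the command. The angle-bracket values are placeholders, and the `path` and `content` values are illustrative.

```terraform
# Assumption: the ID format matches the terraform import command.
import {
  to = anthropic_beta_bedrock_memory.example_beta_bedrock_memory
  id = "<memory_store_id>/<memory_id>"
}

# Placeholder and illustrative values: set these to match the existing memory.
resource "anthropic_beta_bedrock_memory" "example_beta_bedrock_memory" {
  memory_store_id = "<memory_store_id>"
  path            = "/preferences/formatting.md"
  content         = "Prefers short answers, with dates in ISO 8601 format."
}
```

Review the output of `terraform plan` before applying, since arguments that differ from the existing memory can be planned as changes alongside the import.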
