---
# generated by https://github.com/hashicorp/terraform-plugin-docs
page_title: "anthropic_beta_bedrock_memory_store Resource - Anthropic"
subcategory: ""
description: |-
  A memory_store on Amazon Bedrock: a named container for agent memories. Attach a store to a session via resources[].
---

# anthropic_beta_bedrock_memory_store (Resource)

A `memory_store` on Amazon Bedrock: a named container for agent memories. Attach a store to a session via `resources[]`.

## Example Usage

```terraform
resource "anthropic_beta_bedrock_memory_store" "example_beta_bedrock_memory_store" {
  name        = "User Preferences"
  description = "Per-user preferences and project context."
}
```

<!-- schema generated by tfplugindocs -->
## Schema

### Required

- `name` (String) The name of the memory store, 1 to 255 characters long, without control characters. Names don't have to be unique. Shown to the agent in sessions that attach the store.
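
When the name comes from user input, these constraints can be checked at plan time. A minimal sketch, using a hypothetical `store_name` variable:

```terraform
# Hypothetical input variable, not part of the provider schema.
variable "store_name" {
  type    = string
  default = "User Preferences"

  validation {
    condition     = length(var.store_name) >= 1 && length(var.store_name) <= 255
    error_message = "The name must be 1 to 255 characters long."
  }

  validation {
    # regex() fails when nothing matches, so can() is false for a clean name.
    condition     = !can(regex("\\p{Cc}", var.store_name))
    error_message = "The name must not contain control characters."
  }
}

resource "anthropic_beta_bedrock_memory_store" "named" {
  name = var.store_name
}
```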

### Optional

- `backend` (Attributes) Where the store's memories are kept. Omitting it or setting it to null is equivalent to `{"type": "managed"}`. Cannot be updated in place: configuring a different value replaces (destroys and re-creates) the resource. (see [below for nested schema](#nestedatt--backend))
- `betas` (List of String) Values to send in the `anthropic-beta` header, in addition to `managed-agents-2026-04-01` (always sent) and the provider's `betas`. Changing only this list updates the resource in place. If the API stops accepting a value, correct the list and run `terraform apply -refresh=false`.
- `deletion_protection` (Boolean) Whether Terraform refuses to destroy or replace the memory store; either action deletes the store. Defaults to `true`. To destroy or replace the store, set this to `false` and apply that change first.
- `description` (String) Free-text description of what the store contains, up to 1,024 characters. Shown to the agent in sessions that attach the store, so word it to be useful to the agent.
- `metadata` (Map of String) Key-value pairs for your own use. At most 16 pairs, keys up to 64 characters, values up to 512 characters.
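
The optional arguments above can be combined as in this sketch, which also checks the `metadata` limits at plan time. The variable names, the resource label, and the metadata values are hypothetical.

```terraform
# Hypothetical variable: set to false and apply before a destroy or replace.
variable "protect_store" {
  type    = bool
  default = true
}

# Hypothetical variable: null leaves the betas argument unset.
variable "extra_betas" {
  type    = list(string)
  default = null
}

# Hypothetical variable with illustrative values.
variable "store_metadata" {
  type = map(string)
  default = {
    team = "support"
  }

  validation {
    # At most 16 pairs, keys up to 64 characters, values up to 512 characters.
    condition = length(var.store_metadata) <= 16 && alltrue([
      for key, value in var.store_metadata : length(key) <= 64 && length(value) <= 512
    ])
    error_message = "The metadata exceeds the pair, key, or value limits."
  }
}

resource "anthropic_beta_bedrock_memory_store" "preferences" {
  name                = "User Preferences"
  description         = "Per-user preferences and project context."
  betas               = var.extra_betas
  metadata            = var.store_metadata
  deletion_protection = var.protect_store
}
```

With this layout, removing the store takes two steps: run `terraform apply -var='protect_store=false'` to turn off protection, then `terraform destroy -var='protect_store=false'`.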

### Read-Only

- `archived_at` (String) When the memory store was archived. Null if it hasn't been.
- `created_at` (String) When the memory store was created.
- `created_by` (Attributes) The caller that created the memory store. Null when no creator was recorded. (see [below for nested schema](#nestedatt--created_by))
- `id` (String) The unique ID of the memory store (`memstore_...`). Use it to attach the store to a session.
- `resource_arn` (String) ARN of the memory store itself, not of an IAM role. It never changes. Null for a store that was created without one.
- `updated_at` (String) When the memory store was last changed. Archiving the store also updates it, but only the first time the store is archived.
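
Read-only attributes can be passed to other configurations through outputs. A minimal sketch, in which the resource label and output names are hypothetical:

```terraform
resource "anthropic_beta_bedrock_memory_store" "preferences" {
  name = "User Preferences"
}

# Hypothetical output: the ID used to attach the store to a session.
output "memory_store_id" {
  value = anthropic_beta_bedrock_memory_store.preferences.id
}

# Hypothetical output: null for a store that was created without an ARN.
output "memory_store_arn" {
  value = anthropic_beta_bedrock_memory_store.preferences.resource_arn
}

# Hypothetical output: archived_at is null until the store is archived.
output "memory_store_archived" {
  value = anthropic_beta_bedrock_memory_store.preferences.archived_at != null
}
```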

<a id="nestedatt--backend"></a>
### Nested Schema for `backend`

Required:

- `managed` (Attributes) (see [below for nested schema](#nestedatt--backend--managed))

<a id="nestedatt--backend--managed"></a>
### Nested Schema for `backend.managed`
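
No attributes are listed for `managed`, so an explicit backend can likely be written with an empty object. A minimal sketch, assuming the usual nested-attribute syntax (`=` with an object value) and a hypothetical resource label:

```terraform
resource "anthropic_beta_bedrock_memory_store" "explicit_backend" {
  name = "User Preferences"

  # Assumption: an empty object selects the managed backend.
  backend = {
    managed = {}
  }
}
```

Because a different `backend` value replaces the resource, check `terraform plan` before adding this argument to an existing store.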



<a id="nestedatt--created_by"></a>
### Nested Schema for `created_by`

Read-Only:

- `iam_user_actor` (Attributes) (see [below for nested schema](#nestedatt--created_by--iam_user_actor))
- `person_actor` (Attributes) (see [below for nested schema](#nestedatt--created_by--person_actor))
- `role_actor` (Attributes) (see [below for nested schema](#nestedatt--created_by--role_actor))
- `root_user_actor` (Attributes) (see [below for nested schema](#nestedatt--created_by--root_user_actor))

<a id="nestedatt--created_by--iam_user_actor"></a>
### Nested Schema for `created_by.iam_user_actor`

Read-Only:

- `arn` (String) The IAM user's ARN at the time of the request. Renaming the user changes its ARN but not its ID.
- `iam_user_id` (String) The IAM user's unique ID.


<a id="nestedatt--created_by--person_actor"></a>
### Nested Schema for `created_by.person_actor`

Read-Only:

- `issuer` (String) The person's identity provider.
- `subject` (String) The person's subject at that identity provider.


<a id="nestedatt--created_by--role_actor"></a>
### Nested Schema for `created_by.role_actor`

Read-Only:

- `arn` (String) The IAM role's ARN.
- `role_id` (String) The IAM role's unique ID.


<a id="nestedatt--created_by--root_user_actor"></a>
### Nested Schema for `created_by.root_user_actor`

Read-Only:

- `arn` (String) The root user's ARN.
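
Since `created_by` can be null, reading a creator's ARN needs a fallback. In this sketch, the resource label, local, and output names are hypothetical.

```terraform
resource "anthropic_beta_bedrock_memory_store" "preferences" {
  name = "User Preferences"
}

locals {
  # Hypothetical shorthand for the nested attribute.
  creator = anthropic_beta_bedrock_memory_store.preferences.created_by
}

# Each inner try() turns a read on a null object into null. coalesce() fails
# when every argument is null, and the outer try() turns that into null too.
output "creator_arn" {
  value = try(coalesce(
    try(local.creator.iam_user_actor.arn, null),
    try(local.creator.role_actor.arn, null),
    try(local.creator.root_user_actor.arn, null),
  ), null)
}
```

`person_actor` is left out because it has `issuer` and `subject` rather than an ARN.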

## Import

Import an existing memory store by its ID with the [`terraform import` command](https://developer.hashicorp.com/terraform/cli/commands/import), for example:

```shell
terraform import anthropic_beta_bedrock_memory_store.example_beta_bedrock_memory_store '<memory_store_id>'
```
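
On Terraform 1.5 or later, the same import can likely be declared in configuration so that it shows up in `terraform plan` first. A minimal sketch, assuming an `import` block accepts the same ID as the command above:

```terraform
# Assumption: the import block takes the same ID as the CLI command.
# Replace the placeholder with the ID of the existing store.
import {
  to = anthropic_beta_bedrock_memory_store.example_beta_bedrock_memory_store
  id = "<memory_store_id>"
}

# Match these arguments to the existing store to avoid an update after import.
resource "anthropic_beta_bedrock_memory_store" "example_beta_bedrock_memory_store" {
  name        = "User Preferences"
  description = "Per-user preferences and project context."
}
```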
