---
# generated by https://github.com/hashicorp/terraform-plugin-docs
page_title: "anthropic_beta_claude_tag_bundle_target Resource - Anthropic"
subcategory: ""
description: |-
  Attaches one Bundle to one Slack channel or one Slack workspace. More target types may be added.
---

# anthropic_beta_claude_tag_bundle_target (Resource)

Attaches one Bundle to one Slack channel or one Slack workspace. More target types may be added.

## Example Usage

```terraform
resource "anthropic_beta_claude_tag_bundle_target" "example_beta_claude_tag_bundle_target" {
  bundle_id        = "capp_011CZkZjLP1cWxj5EtMmdgbq"
  slack_channel_id = "slch_01SvpyRQK3nN6eH9uhRA7n1q"
  type             = "slack_channel"
}
```
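
The example above targets a channel. A minimal sketch of the workspace case follows, assuming that `type = "slack_workspace"` is paired with `slack_workspace_id` in the same way `type = "slack_channel"` is paired with `slack_channel_id`. The variable name and the resource label `workspace` are hypothetical.

```terraform
# Hypothetical input variable holding the workspace identifier.
variable "target_workspace_id" {
  type        = string
  description = "Slack workspace identifier, starting with slws_."
}

# Assumption: a workspace target sets slack_workspace_id and omits slack_channel_id.
resource "anthropic_beta_claude_tag_bundle_target" "workspace" {
  bundle_id          = "capp_011CZkZjLP1cWxj5EtMmdgbq"
  slack_workspace_id = var.target_workspace_id
  type               = "slack_workspace"
}
```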

<!-- schema generated by tfplugindocs -->
## Schema

### Required

- `bundle_id` (String) The Bundle's identifier, starting with `capp_`.
Cannot be updated in place: changing it replaces (destroys and re-creates) the resource.
- `type` (String) The type of target to attach the Bundle to. Available values: `slack_channel`, `slack_workspace`.
Cannot be updated in place: changing it replaces (destroys and re-creates) the resource.
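
Because changing either required argument destroys and re-creates the resource, it can be useful to guard against an accidental replacement. One possible sketch uses Terraform's built-in `prevent_destroy` lifecycle argument, which is not specific to this provider. The resource label `guarded` is hypothetical.

```terraform
# "guarded" is a hypothetical label; the IDs are the ones from Example Usage.
resource "anthropic_beta_claude_tag_bundle_target" "guarded" {
  bundle_id        = "capp_011CZkZjLP1cWxj5EtMmdgbq"
  slack_channel_id = "slch_01SvpyRQK3nN6eH9uhRA7n1q"
  type             = "slack_channel"

  lifecycle {
    # Terraform rejects any plan that would destroy this resource,
    # including a replacement caused by editing bundle_id or type.
    prevent_destroy = true
  }
}
```

`prevent_destroy` applies only while the resource block is in the configuration. Removing the block removes the protection too.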

### Optional

- `betas` (List of String) Values to send in the `anthropic-beta` header, in addition to `experimental-claude-tag-2026-10-21` (always sent) and the provider's `betas`. Changing only this list updates the resource in place. If the API stops accepting a value, correct the list and run `terraform apply -refresh=false`.
- `slack_channel_id` (String) The identifier of the Slack channel to attach the Bundle to, starting with `slch_`. It is the channel object's `id`, not Slack's `channel_id`.
Cannot be updated in place: changing it replaces (destroys and re-creates) the resource.
- `slack_workspace_id` (String) The identifier of the Slack workspace to attach the Bundle to, starting with `slws_`.
Cannot be updated in place: changing it replaces (destroys and re-creates) the resource.
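
The optional arguments above can be combined to attach one Bundle to several channels. This sketch creates one resource instance per channel, checks the `slch_` prefix before planning, and passes extra `betas` through. The variable names and the label `channels` are hypothetical, and `startswith` requires Terraform 1.3 or later.

```terraform
# Hypothetical input: channel object IDs (slch_...), not Slack's channel_id values.
variable "target_channel_ids" {
  type = set(string)

  validation {
    condition     = alltrue([for id in var.target_channel_ids : startswith(id, "slch_")])
    error_message = "Every channel identifier must start with slch_."
  }
}

# Hypothetical input: extra anthropic-beta header values. null leaves betas unset.
variable "extra_betas" {
  type    = list(string)
  default = null
}

resource "anthropic_beta_claude_tag_bundle_target" "channels" {
  # One instance per channel, keyed by the channel identifier.
  for_each = var.target_channel_ids

  bundle_id        = "capp_011CZkZjLP1cWxj5EtMmdgbq"
  slack_channel_id = each.value
  type             = "slack_channel"

  # Changing only this list updates each instance in place.
  betas = var.extra_betas
}
```

Keying instances by channel identifier with `for_each` means that removing one channel from the set destroys only that channel's instance and leaves the others untouched.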

### Read-Only

- `created_at` (String) Time the Bundle was attached.
- `id` (String) The Bundle Target's opaque identifier, starting with `btgt_`. It is unique across Bundle Targets, and the same Bundle and target always produce the same identifier, even after the Bundle is detached and attached again.
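
Read-only attributes are referenced like any other resource attribute. A minimal sketch that exposes both as outputs is shown here; the label `reported` and the output names are hypothetical.

```terraform
# "reported" is a hypothetical label; the IDs are the ones from Example Usage.
resource "anthropic_beta_claude_tag_bundle_target" "reported" {
  bundle_id        = "capp_011CZkZjLP1cWxj5EtMmdgbq"
  slack_channel_id = "slch_01SvpyRQK3nN6eH9uhRA7n1q"
  type             = "slack_channel"
}

# Hypothetical output: pass the opaque ID along as a whole rather than parsing it.
output "bundle_target_id" {
  value = anthropic_beta_claude_tag_bundle_target.reported.id
}

# Hypothetical output: the time the Bundle was attached.
output "bundle_target_created_at" {
  value = anthropic_beta_claude_tag_bundle_target.reported.created_at
}
```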

## Import

Import is supported with the [`terraform import` command](https://developer.hashicorp.com/terraform/cli/commands/import), for example:

```shell
terraform import anthropic_beta_claude_tag_bundle_target.example_beta_claude_tag_bundle_target '<bundle_id>/<target_id>'
```
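
With Terraform 1.5 or later, the same import can be sketched declaratively with an `import` block, assuming it takes the same `<bundle_id>/<target_id>` identifier as the command. The label `imported` is hypothetical, and the placeholders in `id` must be replaced with real values before use.

```terraform
import {
  to = anthropic_beta_claude_tag_bundle_target.imported

  # Assumption: same ID format as the CLI command. Replace both placeholders.
  id = "<bundle_id>/<target_id>"
}

# "imported" is a hypothetical label; the IDs are the ones from Example Usage.
# Set them to match the existing attachment, since a mismatch in these
# arguments plans a replacement.
resource "anthropic_beta_claude_tag_bundle_target" "imported" {
  bundle_id        = "capp_011CZkZjLP1cWxj5EtMmdgbq"
  slack_channel_id = "slch_01SvpyRQK3nN6eH9uhRA7n1q"
  type             = "slack_channel"
}
```

Running `terraform plan` previews the import, and `terraform apply` records the resource in state.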
