---
# generated by https://github.com/hashicorp/terraform-plugin-docs
page_title: "anthropic_beta_claude_tag_slack_channel Resource - Anthropic"
subcategory: ""
description: |-
  A Slack channel set up for Claude Tag, with the settings it stores or, when read with include_inherited, the settings that apply in it.
  If the channel is already set up, this resource takes it over. The first apply clears any stored enabled, instructions, model, environment_id or guest_policy that settings leaves out, and the plan does not list these changes. A cleared setting falls back to its inherited value, and the old value cannot be restored. reply_mode is the exception: it keeps its current value when settings leaves it out. To see what is stored first, import the channel and run a plan. To keep a setting, add it to settings.
  Clearing enabled can turn Claude on in a channel where it was off, or off in a channel where it was on, so set enabled to the value you want. Clearing a guest_policy of restrict can let Claude answer in the channel while a Slack guest is in it.
  The API can refuse to clear guest_policy, and it refuses to clear an environment_id that names a restricted runner pool. In either case the apply fails and changes nothing, so add the stored value to settings.
  Destroying the resource removes the channel from Claude Tag, along with its existing sessions and memory. Before you destroy or replace it, apply deletion_protection = false and, if Claude is on in the channel, enabled = false.
---

# anthropic_beta_claude_tag_slack_channel (Resource)

A Slack channel set up for Claude Tag, with the settings it stores or, when read with `include_inherited`, the settings that apply in it.

If the channel is already set up, this resource takes it over. The first apply clears any stored `enabled`, `instructions`, `model`, `environment_id` or `guest_policy` that `settings` leaves out, and the plan does not list these changes. A cleared setting falls back to its inherited value, and the old value cannot be restored. `reply_mode` is the exception: it keeps its current value when `settings` leaves it out. To see what is stored first, import the channel and run a plan. To keep a setting, add it to `settings`.

Clearing `enabled` can turn Claude on in a channel where it was off, or off in a channel where it was on, so set `enabled` to the value you want. Clearing a `guest_policy` of `restrict` can let Claude answer in the channel while a Slack guest is in it.

The API can refuse to clear `guest_policy`, and it refuses to clear an `environment_id` that names a restricted runner pool. In either case the apply fails and changes nothing, so add the stored value to `settings`.

Destroying the resource removes the channel from Claude Tag, along with its existing sessions and memory. Before you destroy or replace it, apply `deletion_protection = false` and, if Claude is on in the channel, `enabled = false`.
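
To take over a channel without losing anything, list every setting it already stores. The following is a minimal sketch, assuming the channel stores all five clearable settings. The resource name, variable names and stored values are hypothetical, and selecting a guest policy with an empty object is an assumption based on the nested schema.

```terraform
# Hypothetical inputs: copy these from what the channel currently stores.
variable "stored_model" {
  type = string
}

variable "stored_environment_id" {
  type = string
}

resource "anthropic_beta_claude_tag_slack_channel" "takeover" {
  slack = {
    channel_id   = "C0456EFGH"
    workspace_id = "T0123ABCD"
  }

  # All five clearable settings are listed, so the first apply clears none.
  settings = {
    enabled        = false                 # hypothetical stored value
    instructions   = "Keep replies short." # hypothetical stored value
    model          = var.stored_model
    environment_id = var.stored_environment_id

    # Assumption: a policy is selected by setting it to an empty object.
    guest_policy = {
      restrict = {}
    }

    # reply_mode is omitted, so it keeps its current value.
  }
}
```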

## Example Usage

```terraform
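resource "anthropic_beta_claude_tag_slack_channel" "example_beta_claude_tag_slack_channel" {
  # Changing these identifiers replaces the resource.
  slack = {
    channel_id   = "C0456EFGH"
    workspace_id = "T0123ABCD"
  }
  # model, environment_id and guest_policy are left out, so they are cleared and inherited.
  settings = {
    enabled      = true
    instructions = "Keep replies short."
  }
}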
```

<!-- schema generated by tfplugindocs -->
## Schema

### Required

- `settings` (Attributes) The channel's own settings. If you leave out `enabled`, `instructions`, `model`, `environment_id` or `guest_policy`, Terraform clears that setting, so its value is inherited. This includes the first apply, and a cleared value cannot be restored. To see what is stored first, import the channel and run a plan. `reply_mode` keeps its current value when you leave it out. (see [below for nested schema](#nestedatt--settings))
- `slack` (Attributes) Slack's own identifiers for the channel to set up. The organization must own the workspace. Cannot be updated in place: changing it replaces (destroys and re-creates) the resource. (see [below for nested schema](#nestedatt--slack))

### Optional

- `betas` (List of String) Values to send in the `anthropic-beta` header, in addition to `experimental-claude-tag-2026-10-21` (always sent) and the provider's `betas`. Changing only this list updates the resource in place. If the API stops accepting a value, correct the list and run `terraform apply -refresh=false`.
- `deletion_protection` (Boolean) Whether Terraform refuses to destroy or replace the resource, since either action deletes the Claude Tag Slack channel. Defaults to `true`. To destroy or replace the resource, set this to `false` and apply that change first.
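
Removing a channel takes two steps: an apply that lifts the protection, then the destroy or replace. This sketch shows one possible configuration for the first step; the resource name and `instructions` value are hypothetical.

```terraform
resource "anthropic_beta_claude_tag_slack_channel" "retiring" {
  slack = {
    channel_id   = "C0456EFGH"
    workspace_id = "T0123ABCD"
  }

  # Lift the protection so a later run can destroy or replace the resource.
  deletion_protection = false

  settings = {
    # Needed before removal if Claude is on in the channel.
    enabled = false

    # Hypothetical: keep existing settings listed so this apply does not clear them.
    instructions = "Keep replies short."
  }
}
```

Run `terraform apply` with this configuration, then destroy or replace the resource in a separate run.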

### Read-Only

- `created_at` (String) Time the channel was set up, regardless of how it was set up. It stays the same for as long as `id` does.
- `id` (String) The channel's identifier, starting with `slch_`. It stays the same for as long as the channel is set up, with one exception: a channel that is not configured can get a new identifier. A channel that is removed and set up again also gets a new one. The old identifier keeps returning 404; look the channel up by its Slack identifiers to get the new one.
- `sources` (Attributes) For each setting, the settings level that its value in `settings` comes from. (see [below for nested schema](#nestedatt--sources))
- `updated_at` (String) Time Claude Tag's record of the channel last changed. It moves on every change to a setting, and can also move when data that no response includes changes. Treat a later value as a signal to read the channel again, not as proof that a setting changed. Attaching or detaching a Bundle does not by itself move it.
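
Because `id` can change, consumers may want the Slack identifiers alongside it so they can look the channel up again. A minimal sketch, with hypothetical resource and output names:

```terraform
resource "anthropic_beta_claude_tag_slack_channel" "support" {
  slack = {
    channel_id   = "C0456EFGH"
    workspace_id = "T0123ABCD"
  }
  settings = {
    enabled = true
  }
}

# Hypothetical output: pairs the slch_ identifier with the Slack lookup keys.
output "support_channel" {
  value = {
    id           = anthropic_beta_claude_tag_slack_channel.support.id
    channel_id   = anthropic_beta_claude_tag_slack_channel.support.slack.channel_id
    workspace_id = anthropic_beta_claude_tag_slack_channel.support.slack.workspace_id
  }
}
```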

<a id="nestedatt--settings"></a>
### Nested Schema for `settings`

Optional:

- `enabled` (Boolean) Whether Claude is on. `true` on a channel turns Claude on in it even when its workspace stores `false`. Null clears it.

  In Terraform, if you leave `enabled` out of the configuration or remove it, Terraform clears the stored value, so it is inherited. Claude is on when no level sets `enabled`, so clearing a stored `false` can turn Claude on. To keep Claude off, set `enabled = false`.
- `environment_id` (String) The environment Claude's sessions run in: either the identifier of an active environment in the organization (starting with `env_`), or the identifier of a self-hosted runner pool in the organization that every member may use (starting with `ccpool_`). Null clears it.
- `guest_policy` (Attributes) What Claude does in a channel while a Slack guest is in it. Null clears it. (see [below for nested schema](#nestedatt--settings--guest_policy))
- `instructions` (String) Instructions for Claude, up to 8,192 characters after leading and trailing white space is trimmed. Null or blank text clears them.
- `model` (String) The model Claude uses: the identifier of a model, or the name of a model line, that the organization is entitled to for Claude Tag. Null clears it.
- `reply_mode` (Attributes) How Claude takes part in the channel: `automatic`, `mention_only`, `always_awake` or `thread`. Only channels accept a reply mode: a workspace update that sends a value is refused, and one that sends null changes nothing. A stored reply mode can be changed but never cleared, so null sent to a channel that stores none changes nothing, and null sent to a channel that stores one is refused. To get Claude's default behavior, send `automatic`. (see [below for nested schema](#nestedatt--settings--reply_mode))
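
Since null clears `instructions` and `environment_id`, nullable variables are one way to let callers choose between storing a value and inheriting one. This is a minimal sketch with hypothetical variable and resource names.

```terraform
# Hypothetical input: null clears the setting, so it is inherited.
variable "instructions" {
  type    = string
  default = null

  validation {
    condition     = var.instructions == null ? true : length(trimspace(var.instructions)) <= 8192
    error_message = "Instructions must be at most 8,192 characters after trimming."
  }
}

# Hypothetical input: an env_ or ccpool_ identifier, or null to inherit.
variable "environment_id" {
  type    = string
  default = null
}

resource "anthropic_beta_claude_tag_slack_channel" "configurable" {
  slack = {
    channel_id   = "C0456EFGH"
    workspace_id = "T0123ABCD"
  }
  settings = {
    # Set explicitly so Claude's on or off state does not depend on inheritance.
    enabled        = true
    instructions   = var.instructions
    environment_id = var.environment_id
  }
}
```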

<a id="nestedatt--settings--guest_policy"></a>
### Nested Schema for `settings.guest_policy`

Optional:

- `allow` (Attributes) (see [below for nested schema](#nestedatt--settings--guest_policy--allow))
- `channel_only` (Attributes) (see [below for nested schema](#nestedatt--settings--guest_policy--channel_only))
- `restrict` (Attributes) (see [below for nested schema](#nestedatt--settings--guest_policy--restrict))
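
None of these options has attributes of its own. A minimal sketch, assuming a policy is selected by setting exactly one option to an empty object; the resource name is hypothetical:

```terraform
resource "anthropic_beta_claude_tag_slack_channel" "guest_restricted" {
  slack = {
    channel_id   = "C0456EFGH"
    workspace_id = "T0123ABCD"
  }
  settings = {
    enabled = true

    # Assumption: set one of allow, channel_only or restrict to {}.
    guest_policy = {
      restrict = {}
    }
  }
}
```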

<a id="nestedatt--settings--guest_policy--allow"></a>
### Nested Schema for `settings.guest_policy.allow`


<a id="nestedatt--settings--guest_policy--channel_only"></a>
### Nested Schema for `settings.guest_policy.channel_only`


<a id="nestedatt--settings--guest_policy--restrict"></a>
### Nested Schema for `settings.guest_policy.restrict`



<a id="nestedatt--settings--reply_mode"></a>
### Nested Schema for `settings.reply_mode`

Optional:

- `always_awake` (Attributes) (see [below for nested schema](#nestedatt--settings--reply_mode--always_awake))
- `automatic` (Attributes) (see [below for nested schema](#nestedatt--settings--reply_mode--automatic))
- `mention_only` (Attributes) (see [below for nested schema](#nestedatt--settings--reply_mode--mention_only))
- `thread` (Attributes) (see [below for nested schema](#nestedatt--settings--reply_mode--thread))
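
A stored reply mode cannot be cleared, so returning to Claude's default behavior means setting `automatic` rather than removing `reply_mode`. A minimal sketch, assuming a mode is selected by setting exactly one option to an empty object; the resource name is hypothetical:

```terraform
resource "anthropic_beta_claude_tag_slack_channel" "default_replies" {
  slack = {
    channel_id   = "C0456EFGH"
    workspace_id = "T0123ABCD"
  }
  settings = {
    enabled = true

    # Omitting reply_mode would keep whatever mode the channel stores.
    # Assumption: set one mode to {} to select it.
    reply_mode = {
      automatic = {}
    }
  }
}
```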

<a id="nestedatt--settings--reply_mode--always_awake"></a>
### Nested Schema for `settings.reply_mode.always_awake`


<a id="nestedatt--settings--reply_mode--automatic"></a>
### Nested Schema for `settings.reply_mode.automatic`


<a id="nestedatt--settings--reply_mode--mention_only"></a>
### Nested Schema for `settings.reply_mode.mention_only`


<a id="nestedatt--settings--reply_mode--thread"></a>
### Nested Schema for `settings.reply_mode.thread`




<a id="nestedatt--slack"></a>
### Nested Schema for `slack`

Required:

- `channel_id` (String) Slack's identifier for the channel, starting with `C` or `G`, such as `C0456EFGH`.
- `workspace_id` (String) Slack's identifier for the workspace the channel is in, starting with `T`, such as `T0123ABCD`.
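
A wrong identifier here can trigger a replacement, so it may be worth checking the documented prefixes before planning. This sketch checks only the first character; the variable and resource names are hypothetical.

```terraform
# Hypothetical input for slack.channel_id.
variable "channel_id" {
  type = string

  validation {
    condition     = can(regex("^[CG]", var.channel_id))
    error_message = "A Slack channel identifier starts with C or G."
  }
}

# Hypothetical input for slack.workspace_id.
variable "workspace_id" {
  type = string

  validation {
    condition     = can(regex("^T", var.workspace_id))
    error_message = "A Slack workspace identifier starts with T."
  }
}

resource "anthropic_beta_claude_tag_slack_channel" "validated" {
  slack = {
    channel_id   = var.channel_id
    workspace_id = var.workspace_id
  }
  settings = {
    enabled = true
  }
}
```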


<a id="nestedatt--sources"></a>
### Nested Schema for `sources`

Read-Only:

- `enabled` (Attributes) The settings level `enabled` comes from. (see [below for nested schema](#nestedatt--sources--enabled))
- `environment_id` (Attributes) The settings level `environment_id` comes from. (see [below for nested schema](#nestedatt--sources--environment_id))
- `guest_policy` (Attributes) The settings level `guest_policy` comes from. (see [below for nested schema](#nestedatt--sources--guest_policy))
- `instructions` (Attributes List) Every settings level that contributes text to `instructions`, broadest first, in the order their text is joined. Empty when none does. (see [below for nested schema](#nestedatt--sources--instructions))
- `model` (Attributes) The settings level `model` comes from. (see [below for nested schema](#nestedatt--sources--model))
- `reply_mode` (Attributes) The settings level `reply_mode` comes from: the channel, when it stores a mode. With `include_inherited=true` and no stored mode, the level is `default`. (see [below for nested schema](#nestedatt--sources--reply_mode))
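
One way to read these attributes is to reduce each one to the name of its level. This is a minimal sketch, assuming that at most one level attribute is non-null per setting; the resource and output names are hypothetical.

```terraform
resource "anthropic_beta_claude_tag_slack_channel" "inspected" {
  slack = {
    channel_id   = "C0456EFGH"
    workspace_id = "T0123ABCD"
  }
  settings = {
    enabled = true
  }
}

locals {
  sources = anthropic_beta_claude_tag_slack_channel.inspected.sources
}

# Hypothetical output: maps each single-level setting to its level name.
output "setting_levels" {
  value = {
    for name in ["enabled", "environment_id", "guest_policy", "model", "reply_mode"] :
    # Assumption: at most one level is non-null. try() yields null on any
    # error, such as a source that is itself null.
    name => try(one([for level, detail in local.sources[name] : level if detail != null]), null)
  }
}
```

`instructions` is left out because it is a list of levels rather than a single level.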

<a id="nestedatt--sources--enabled"></a>
### Nested Schema for `sources.enabled`

Read-Only:

- `default` (Attributes) (see [below for nested schema](#nestedatt--sources--enabled--default))
- `slack_channel` (Attributes) (see [below for nested schema](#nestedatt--sources--enabled--slack_channel))
- `slack_default` (Attributes) (see [below for nested schema](#nestedatt--sources--enabled--slack_default))
- `slack_grid_channel` (Attributes) (see [below for nested schema](#nestedatt--sources--enabled--slack_grid_channel))
- `slack_parent_channel` (Attributes) (see [below for nested schema](#nestedatt--sources--enabled--slack_parent_channel))
- `slack_workspace` (Attributes) (see [below for nested schema](#nestedatt--sources--enabled--slack_workspace))

<a id="nestedatt--sources--enabled--default"></a>
### Nested Schema for `sources.enabled.default`


<a id="nestedatt--sources--enabled--slack_channel"></a>
### Nested Schema for `sources.enabled.slack_channel`

Read-Only:

- `slack_channel_id` (String) The channel's identifier, starting with `slch_`.


<a id="nestedatt--sources--enabled--slack_default"></a>
### Nested Schema for `sources.enabled.slack_default`


<a id="nestedatt--sources--enabled--slack_grid_channel"></a>
### Nested Schema for `sources.enabled.slack_grid_channel`

Read-Only:

- `slack` (Attributes) Slack's own identifiers for the channel under the other workspace that the setting comes from. (see [below for nested schema](#nestedatt--sources--enabled--slack_grid_channel--slack))

<a id="nestedatt--sources--enabled--slack_grid_channel--slack"></a>
### Nested Schema for `sources.enabled.slack_grid_channel.slack`

Read-Only:

- `channel_id` (String) Slack's identifier for the channel, starting with `C` or `G`, such as `C0456EFGH`.
- `workspace_id` (String) Slack's identifier for the workspace the channel is in, starting with `T`, such as `T0123ABCD`.



<a id="nestedatt--sources--enabled--slack_parent_channel"></a>
### Nested Schema for `sources.enabled.slack_parent_channel`

Read-Only:

- `slack_channel_id` (String) The parent channel's identifier, starting with `slch_`.


<a id="nestedatt--sources--enabled--slack_workspace"></a>
### Nested Schema for `sources.enabled.slack_workspace`

Read-Only:

- `slack_workspace_id` (String) The workspace's identifier, starting with `slws_`.



<a id="nestedatt--sources--environment_id"></a>
### Nested Schema for `sources.environment_id`

Read-Only:

- `default` (Attributes) (see [below for nested schema](#nestedatt--sources--environment_id--default))
- `slack_channel` (Attributes) (see [below for nested schema](#nestedatt--sources--environment_id--slack_channel))
- `slack_default` (Attributes) (see [below for nested schema](#nestedatt--sources--environment_id--slack_default))
- `slack_grid_channel` (Attributes) (see [below for nested schema](#nestedatt--sources--environment_id--slack_grid_channel))
- `slack_parent_channel` (Attributes) (see [below for nested schema](#nestedatt--sources--environment_id--slack_parent_channel))
- `slack_workspace` (Attributes) (see [below for nested schema](#nestedatt--sources--environment_id--slack_workspace))

<a id="nestedatt--sources--environment_id--default"></a>
### Nested Schema for `sources.environment_id.default`


<a id="nestedatt--sources--environment_id--slack_channel"></a>
### Nested Schema for `sources.environment_id.slack_channel`

Read-Only:

- `slack_channel_id` (String) The channel's identifier, starting with `slch_`.


<a id="nestedatt--sources--environment_id--slack_default"></a>
### Nested Schema for `sources.environment_id.slack_default`


<a id="nestedatt--sources--environment_id--slack_grid_channel"></a>
### Nested Schema for `sources.environment_id.slack_grid_channel`

Read-Only:

- `slack` (Attributes) Slack's own identifiers for the channel under the other workspace that the setting comes from. (see [below for nested schema](#nestedatt--sources--environment_id--slack_grid_channel--slack))

<a id="nestedatt--sources--environment_id--slack_grid_channel--slack"></a>
### Nested Schema for `sources.environment_id.slack_grid_channel.slack`

Read-Only:

- `channel_id` (String) Slack's identifier for the channel, starting with `C` or `G`, such as `C0456EFGH`.
- `workspace_id` (String) Slack's identifier for the workspace the channel is in, starting with `T`, such as `T0123ABCD`.



<a id="nestedatt--sources--environment_id--slack_parent_channel"></a>
### Nested Schema for `sources.environment_id.slack_parent_channel`

Read-Only:

- `slack_channel_id` (String) The parent channel's identifier, starting with `slch_`.


<a id="nestedatt--sources--environment_id--slack_workspace"></a>
### Nested Schema for `sources.environment_id.slack_workspace`

Read-Only:

- `slack_workspace_id` (String) The workspace's identifier, starting with `slws_`.



<a id="nestedatt--sources--guest_policy"></a>
### Nested Schema for `sources.guest_policy`

Read-Only:

- `default` (Attributes) (see [below for nested schema](#nestedatt--sources--guest_policy--default))
- `slack_channel` (Attributes) (see [below for nested schema](#nestedatt--sources--guest_policy--slack_channel))
- `slack_default` (Attributes) (see [below for nested schema](#nestedatt--sources--guest_policy--slack_default))
- `slack_grid_channel` (Attributes) (see [below for nested schema](#nestedatt--sources--guest_policy--slack_grid_channel))
- `slack_parent_channel` (Attributes) (see [below for nested schema](#nestedatt--sources--guest_policy--slack_parent_channel))
- `slack_workspace` (Attributes) (see [below for nested schema](#nestedatt--sources--guest_policy--slack_workspace))

<a id="nestedatt--sources--guest_policy--default"></a>
### Nested Schema for `sources.guest_policy.default`


<a id="nestedatt--sources--guest_policy--slack_channel"></a>
### Nested Schema for `sources.guest_policy.slack_channel`

Read-Only:

- `slack_channel_id` (String) The channel's identifier, starting with `slch_`.


<a id="nestedatt--sources--guest_policy--slack_default"></a>
### Nested Schema for `sources.guest_policy.slack_default`


<a id="nestedatt--sources--guest_policy--slack_grid_channel"></a>
### Nested Schema for `sources.guest_policy.slack_grid_channel`

Read-Only:

- `slack` (Attributes) Slack's own identifiers for the channel under the other workspace that the setting comes from. (see [below for nested schema](#nestedatt--sources--guest_policy--slack_grid_channel--slack))

<a id="nestedatt--sources--guest_policy--slack_grid_channel--slack"></a>
### Nested Schema for `sources.guest_policy.slack_grid_channel.slack`

Read-Only:

- `channel_id` (String) Slack's identifier for the channel, starting with `C` or `G`, such as `C0456EFGH`.
- `workspace_id` (String) Slack's identifier for the workspace the channel is in, starting with `T`, such as `T0123ABCD`.



<a id="nestedatt--sources--guest_policy--slack_parent_channel"></a>
### Nested Schema for `sources.guest_policy.slack_parent_channel`

Read-Only:

- `slack_channel_id` (String) The parent channel's identifier, starting with `slch_`.


<a id="nestedatt--sources--guest_policy--slack_workspace"></a>
### Nested Schema for `sources.guest_policy.slack_workspace`

Read-Only:

- `slack_workspace_id` (String) The workspace's identifier, starting with `slws_`.



<a id="nestedatt--sources--instructions"></a>
### Nested Schema for `sources.instructions`

Read-Only:

- `default` (Attributes) (see [below for nested schema](#nestedatt--sources--instructions--default))
- `slack_channel` (Attributes) (see [below for nested schema](#nestedatt--sources--instructions--slack_channel))
- `slack_default` (Attributes) (see [below for nested schema](#nestedatt--sources--instructions--slack_default))
- `slack_grid_channel` (Attributes) (see [below for nested schema](#nestedatt--sources--instructions--slack_grid_channel))
- `slack_parent_channel` (Attributes) (see [below for nested schema](#nestedatt--sources--instructions--slack_parent_channel))
- `slack_workspace` (Attributes) (see [below for nested schema](#nestedatt--sources--instructions--slack_workspace))
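
Each list element describes one contributing level, so a `for` expression can list the levels in the order their text is joined. A minimal sketch, assuming exactly one level attribute is non-null per element; the resource and output names are hypothetical:

```terraform
resource "anthropic_beta_claude_tag_slack_channel" "layered" {
  slack = {
    channel_id   = "C0456EFGH"
    workspace_id = "T0123ABCD"
  }
  settings = {
    enabled      = true
    instructions = "Keep replies short."
  }
}

# Hypothetical output: level names, broadest first.
output "instruction_levels" {
  value = [
    for entry in anthropic_beta_claude_tag_slack_channel.layered.sources.instructions :
    # Assumption: one non-null level per element.
    one([for level, detail in entry : level if detail != null])
  ]
}
```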

<a id="nestedatt--sources--instructions--default"></a>
### Nested Schema for `sources.instructions.default`


<a id="nestedatt--sources--instructions--slack_channel"></a>
### Nested Schema for `sources.instructions.slack_channel`

Read-Only:

- `slack_channel_id` (String) The channel's identifier, starting with `slch_`.


<a id="nestedatt--sources--instructions--slack_default"></a>
### Nested Schema for `sources.instructions.slack_default`


<a id="nestedatt--sources--instructions--slack_grid_channel"></a>
### Nested Schema for `sources.instructions.slack_grid_channel`

Read-Only:

- `slack` (Attributes) Slack's own identifiers for the channel under the other workspace that the setting comes from. (see [below for nested schema](#nestedatt--sources--instructions--slack_grid_channel--slack))

<a id="nestedatt--sources--instructions--slack_grid_channel--slack"></a>
### Nested Schema for `sources.instructions.slack_grid_channel.slack`

Read-Only:

- `channel_id` (String) Slack's identifier for the channel, starting with `C` or `G`, such as `C0456EFGH`.
- `workspace_id` (String) Slack's identifier for the workspace the channel is in, starting with `T`, such as `T0123ABCD`.



<a id="nestedatt--sources--instructions--slack_parent_channel"></a>
### Nested Schema for `sources.instructions.slack_parent_channel`

Read-Only:

- `slack_channel_id` (String) The parent channel's identifier, starting with `slch_`.


<a id="nestedatt--sources--instructions--slack_workspace"></a>
### Nested Schema for `sources.instructions.slack_workspace`

Read-Only:

- `slack_workspace_id` (String) The workspace's identifier, starting with `slws_`.



<a id="nestedatt--sources--model"></a>
### Nested Schema for `sources.model`

Read-Only:

- `default` (Attributes) (see [below for nested schema](#nestedatt--sources--model--default))
- `slack_channel` (Attributes) (see [below for nested schema](#nestedatt--sources--model--slack_channel))
- `slack_default` (Attributes) (see [below for nested schema](#nestedatt--sources--model--slack_default))
- `slack_grid_channel` (Attributes) (see [below for nested schema](#nestedatt--sources--model--slack_grid_channel))
- `slack_parent_channel` (Attributes) (see [below for nested schema](#nestedatt--sources--model--slack_parent_channel))
- `slack_workspace` (Attributes) (see [below for nested schema](#nestedatt--sources--model--slack_workspace))

<a id="nestedatt--sources--model--default"></a>
### Nested Schema for `sources.model.default`


<a id="nestedatt--sources--model--slack_channel"></a>
### Nested Schema for `sources.model.slack_channel`

Read-Only:

- `slack_channel_id` (String) The channel's identifier, starting with `slch_`.


<a id="nestedatt--sources--model--slack_default"></a>
### Nested Schema for `sources.model.slack_default`


<a id="nestedatt--sources--model--slack_grid_channel"></a>
### Nested Schema for `sources.model.slack_grid_channel`

Read-Only:

- `slack` (Attributes) Slack's own identifiers for the channel under the other workspace that the setting comes from. (see [below for nested schema](#nestedatt--sources--model--slack_grid_channel--slack))

<a id="nestedatt--sources--model--slack_grid_channel--slack"></a>
### Nested Schema for `sources.model.slack_grid_channel.slack`

Read-Only:

- `channel_id` (String) Slack's identifier for the channel, starting with `C` or `G`, such as `C0456EFGH`.
- `workspace_id` (String) Slack's identifier for the workspace the channel is in, starting with `T`, such as `T0123ABCD`.



<a id="nestedatt--sources--model--slack_parent_channel"></a>
### Nested Schema for `sources.model.slack_parent_channel`

Read-Only:

- `slack_channel_id` (String) The parent channel's identifier, starting with `slch_`.


<a id="nestedatt--sources--model--slack_workspace"></a>
### Nested Schema for `sources.model.slack_workspace`

Read-Only:

- `slack_workspace_id` (String) The workspace's identifier, starting with `slws_`.



<a id="nestedatt--sources--reply_mode"></a>
### Nested Schema for `sources.reply_mode`

Read-Only:

- `default` (Attributes) (see [below for nested schema](#nestedatt--sources--reply_mode--default))
- `slack_channel` (Attributes) (see [below for nested schema](#nestedatt--sources--reply_mode--slack_channel))
- `slack_default` (Attributes) (see [below for nested schema](#nestedatt--sources--reply_mode--slack_default))
- `slack_grid_channel` (Attributes) (see [below for nested schema](#nestedatt--sources--reply_mode--slack_grid_channel))
- `slack_parent_channel` (Attributes) (see [below for nested schema](#nestedatt--sources--reply_mode--slack_parent_channel))
- `slack_workspace` (Attributes) (see [below for nested schema](#nestedatt--sources--reply_mode--slack_workspace))

<a id="nestedatt--sources--reply_mode--default"></a>
### Nested Schema for `sources.reply_mode.default`


<a id="nestedatt--sources--reply_mode--slack_channel"></a>
### Nested Schema for `sources.reply_mode.slack_channel`

Read-Only:

- `slack_channel_id` (String) The channel's identifier, starting with `slch_`.


<a id="nestedatt--sources--reply_mode--slack_default"></a>
### Nested Schema for `sources.reply_mode.slack_default`


<a id="nestedatt--sources--reply_mode--slack_grid_channel"></a>
### Nested Schema for `sources.reply_mode.slack_grid_channel`

Read-Only:

- `slack` (Attributes) Slack's own identifiers for the channel under the other workspace that the setting comes from. (see [below for nested schema](#nestedatt--sources--reply_mode--slack_grid_channel--slack))

<a id="nestedatt--sources--reply_mode--slack_grid_channel--slack"></a>
### Nested Schema for `sources.reply_mode.slack_grid_channel.slack`

Read-Only:

- `channel_id` (String) Slack's identifier for the channel, starting with `C` or `G`, such as `C0456EFGH`.
- `workspace_id` (String) Slack's identifier for the workspace the channel is in, starting with `T`, such as `T0123ABCD`.



<a id="nestedatt--sources--reply_mode--slack_parent_channel"></a>
### Nested Schema for `sources.reply_mode.slack_parent_channel`

Read-Only:

- `slack_channel_id` (String) The parent channel's identifier, starting with `slch_`.


<a id="nestedatt--sources--reply_mode--slack_workspace"></a>
### Nested Schema for `sources.reply_mode.slack_workspace`

Read-Only:

- `slack_workspace_id` (String) The workspace's identifier, starting with `slws_`.

## Import

Import is supported with the [`terraform import` command](https://developer.hashicorp.com/terraform/cli/commands/import), for example:

```shell
terraform import anthropic_beta_claude_tag_slack_channel.example_beta_claude_tag_slack_channel '<id>'
```
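
In Terraform 1.5 and later, an `import` block can express the same import in configuration. This is a minimal sketch, assuming the block accepts the same `<id>` value as the command and that the resulting plan shows how the stored settings differ from `settings`.

```terraform
import {
  to = anthropic_beta_claude_tag_slack_channel.example_beta_claude_tag_slack_channel
  id = "<id>" # assumption: the same value the command takes
}

resource "anthropic_beta_claude_tag_slack_channel" "example_beta_claude_tag_slack_channel" {
  slack = {
    channel_id   = "C0456EFGH"
    workspace_id = "T0123ABCD"
  }
  settings = {
    enabled = true
  }
}
```

Run `terraform plan` and add any stored setting you want to keep to `settings` before you apply, because the apply performs the import and the planned update in the same run.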
