---
# generated by https://github.com/hashicorp/terraform-plugin-docs
page_title: "anthropic_beta_claude_tag_slack_workspace Resource - Anthropic"
subcategory: ""
description: |-
  A Slack workspace the organization has connected, either directly or through its Slack Enterprise Grid, together with the settings it stores or, with include_inherited, the settings that apply in it.
  A Slack workspace may already store settings, for example from claude.ai. The first apply clears any stored enabled, instructions, model, environment_id or guest_policy that settings leaves out, and the plan does not list these changes. A cleared setting falls back to its inherited value, and its old value cannot be restored. Clearing enabled can turn Claude on in a workspace where it was off, or off in a workspace where it was on, so set enabled to the value you want. A workspace connected in claude.ai stores enabled = false until Claude Tag is launched there. Clearing that value can turn Claude on before the setup has saved a monthly spend limit for Claude Tag, so check the limit in claude.ai, in Settings under Usage. Clearing a guest_policy of restrict can let Claude answer in the workspace's channels while a Slack guest is in them. To see what is stored before the first apply, import the workspace and run a plan. To keep a setting, add it to settings. The API can refuse to clear guest_policy, and it refuses to clear an environment_id that names a restricted runner pool. In either case the apply fails and changes nothing, so add the stored value to settings.
  Destroying this resource removes it from the Terraform state but does not change it in the API. To clear the workspace's settings, apply settings = {} before you remove the resource.
---

# anthropic_beta_claude_tag_slack_workspace (Resource)

A Slack workspace the organization has connected, either directly or through its Slack Enterprise Grid, together with the settings it stores or, with `include_inherited`, the settings that apply in it.

A Slack workspace may already store settings, for example from claude.ai. The first apply clears any stored `enabled`, `instructions`, `model`, `environment_id` or `guest_policy` that `settings` leaves out, and the plan does not list these changes. A cleared setting falls back to its inherited value, and its old value cannot be restored. In particular:

- Clearing `enabled` can turn Claude on in a workspace where it was off, or off in a workspace where it was on, so set `enabled` to the value you want.
- A workspace connected in claude.ai stores `enabled = false` until Claude Tag is launched there. Clearing that value can turn Claude on before the setup has saved a monthly spend limit for Claude Tag, so check the limit in claude.ai, in Settings under Usage.
- Clearing a `guest_policy` of `restrict` can let Claude answer in the workspace's channels while a Slack guest is in them.

To see what is stored before the first apply, import the workspace and run a plan. To keep a setting, add it to `settings`.

The API can refuse to clear `guest_policy`, and it refuses to clear an `environment_id` that names a restricted runner pool. In either case the apply fails and changes nothing, so add the stored value to `settings`.
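
A minimal sketch of the import-then-plan check, assuming Terraform 1.5 or later (for `import` blocks) and assuming the import ID is the workspace's `slws_` identifier. The resource name `existing` is hypothetical.

```terraform
# Assumption: the import ID is the workspace's `slws_` identifier.
import {
  to = anthropic_beta_claude_tag_slack_workspace.existing
  id = "slws_01Hq8TzW5mKc2YbX7vNd4RfJ"
}

# Hypothetical resource name.
resource "anthropic_beta_claude_tag_slack_workspace" "existing" {
  id = "slws_01Hq8TzW5mKc2YbX7vNd4RfJ"

  # Empty on purpose, so the plan should show each stored setting as a removal.
  # Do not apply this as written: applying it clears the stored settings.
  settings = {}
}
```

Run `terraform plan` only, copy each stored value you want to keep into `settings`, and plan again until no unwanted removal remains.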

Destroying this resource removes it from the Terraform state but does not change it in the API. To clear the workspace's settings, apply `settings = {}` before you remove the resource.
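
A sketch of the first step of that cleanup; the resource name `retiring` is hypothetical. Apply this configuration, then delete the resource block and apply again.

```terraform
# Hypothetical resource name.
resource "anthropic_beta_claude_tag_slack_workspace" "retiring" {
  id = "slws_01Hq8TzW5mKc2YbX7vNd4RfJ"

  # Clears the workspace's own settings, so each one is inherited.
  # This also clears `enabled`, which can turn Claude on in the workspace.
  settings = {}
}
```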

## Example Usage

```terraform
resource "anthropic_beta_claude_tag_slack_workspace" "example_beta_claude_tag_slack_workspace" {
  id = "slws_01Hq8TzW5mKc2YbX7vNd4RfJ"
  settings = {
    enabled      = true
    instructions = "Keep replies short."
  }
}
```

<!-- schema generated by tfplugindocs -->
## Schema

### Required

- `id` (String) The workspace's identifier, starting with `slws_`.
- `settings` (Attributes) The workspace's own settings. If you leave a setting out, Terraform clears it, so it is inherited. The first apply does this too, and a cleared setting cannot be restored. To see what is stored first, import the workspace and run a plan. (see [below for nested schema](#nestedatt--settings))

### Optional

- `betas` (List of String) Values to send in the `anthropic-beta` header, in addition to `experimental-claude-tag-2026-10-21` (always sent) and the provider's `betas`. Changing only this list updates the resource in place. If the API stops accepting a value, correct the list and run `terraform apply -refresh=false`.
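
A sketch of adding one extra header value for this resource only. The resource name `with_betas` and the value `example-beta-value` are hypothetical placeholders, not a real beta.

```terraform
# Hypothetical resource name.
resource "anthropic_beta_claude_tag_slack_workspace" "with_betas" {
  id = "slws_01Hq8TzW5mKc2YbX7vNd4RfJ"

  # Hypothetical value. It is sent in `anthropic-beta` alongside
  # `experimental-claude-tag-2026-10-21` and the provider's own `betas`.
  betas = ["example-beta-value"]

  settings = {
    enabled = true
  }
}
```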

### Read-Only

- `created_at` (String) Time the workspace was set up, however it was set up. It stays the same for as long as `id` does.
- `slack` (Attributes) Slack's own identifier for the workspace. (see [below for nested schema](#nestedatt--slack))
- `sources` (Attributes) For each setting, the settings level that its value in `settings` comes from. (see [below for nested schema](#nestedatt--sources))
- `updated_at` (String) Time Claude Tag's record of the workspace last changed. It advances on every change to a setting, and can also advance when something that no API response includes changes. A later value therefore means you should read the workspace again, not necessarily that a setting changed. Attaching or detaching a Bundle does not by itself advance it.

<a id="nestedatt--settings"></a>
### Nested Schema for `settings`

Optional:

- `enabled` (Boolean) Whether Claude is on. `true` on a channel turns Claude on in it even when its workspace stores `false`. Null clears it. In Terraform, if you leave `enabled` out of the configuration or remove it, Terraform clears the stored value, so it is inherited. Claude is on when nothing sets `enabled`, so clearing a stored `false` can turn Claude on. To keep Claude off, set `enabled = false`.
- `environment_id` (String) The environment Claude's sessions run in: the identifier of an active environment of the organization, starting with `env_`, or of a self-hosted runner pool of the organization that every member may use, starting with `ccpool_`. Null clears it.
- `guest_policy` (Attributes) What Claude does in a channel while a Slack guest is in it. Null clears it. (see [below for nested schema](#nestedatt--settings--guest_policy))
- `instructions` (String) Instructions for Claude, up to 8,192 characters after leading and trailing white space is trimmed. Null or blank text clears them.
- `model` (String) The model Claude uses: the identifier of a model, or the name of a model line, that the organization is entitled to for Claude Tag. Null clears it.
- `reply_mode` (Attributes) How Claude takes part in a channel: `automatic`, `mention_only`, `always_awake` or `thread`. Only a channel accepts a reply mode: a workspace update that sends a value is refused, and one that sends null changes nothing, so leave it out of this resource. On a channel, a stored reply mode can be changed but never cleared: null changes nothing if the channel stores no mode and is refused if it stores one. To get Claude's default behavior, send `automatic`. (see [below for nested schema](#nestedatt--settings--reply_mode))
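
A sketch that sets the scalar settings explicitly so none of them is cleared by omission. The variable names and the resource name `pinned` are hypothetical. The length check is an approximation, because Terraform's `length` may count characters differently from the API.

```terraform
# Hypothetical variables; supply values valid for your organization.
variable "claude_environment_id" {
  type = string

  validation {
    # Accept an environment (`env_`) or a runner pool (`ccpool_`) identifier.
    condition     = can(regex("^(env_|ccpool_)", var.claude_environment_id))
    error_message = "The value must start with env_ or ccpool_."
  }
}

variable "claude_model" {
  type = string
}

variable "claude_instructions" {
  type = string

  validation {
    # Approximates the 8,192-character limit, measured after trimming.
    condition     = length(trimspace(var.claude_instructions)) <= 8192
    error_message = "Instructions must be at most 8,192 characters after trimming."
  }
}

# Hypothetical resource name.
resource "anthropic_beta_claude_tag_slack_workspace" "pinned" {
  id = "slws_01Hq8TzW5mKc2YbX7vNd4RfJ"

  settings = {
    enabled        = false # Explicit, so Claude is not turned on by inheritance.
    environment_id = var.claude_environment_id
    model          = var.claude_model
    instructions   = var.claude_instructions
    # `reply_mode` is left out: a workspace refuses a value for it.
    # `guest_policy` is left out here, so any stored policy is cleared.
  }
}
```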

<a id="nestedatt--settings--guest_policy"></a>
### Nested Schema for `settings.guest_policy`

Optional:

- `allow` (Attributes) (see [below for nested schema](#nestedatt--settings--guest_policy--allow))
- `channel_only` (Attributes) (see [below for nested schema](#nestedatt--settings--guest_policy--channel_only))
- `restrict` (Attributes) (see [below for nested schema](#nestedatt--settings--guest_policy--restrict))
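
Each option has no attributes of its own. A sketch of choosing `restrict` by setting it to an empty object; the resource name `restricted` is hypothetical.

```terraform
# Hypothetical resource name.
resource "anthropic_beta_claude_tag_slack_workspace" "restricted" {
  id = "slws_01Hq8TzW5mKc2YbX7vNd4RfJ"

  settings = {
    enabled = true

    guest_policy = {
      restrict = {}
    }
  }
}
```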

<a id="nestedatt--settings--guest_policy--allow"></a>
### Nested Schema for `settings.guest_policy.allow`


<a id="nestedatt--settings--guest_policy--channel_only"></a>
### Nested Schema for `settings.guest_policy.channel_only`


<a id="nestedatt--settings--guest_policy--restrict"></a>
### Nested Schema for `settings.guest_policy.restrict`



<a id="nestedatt--settings--reply_mode"></a>
### Nested Schema for `settings.reply_mode`

Optional:

- `always_awake` (Attributes) (see [below for nested schema](#nestedatt--settings--reply_mode--always_awake))
- `automatic` (Attributes) (see [below for nested schema](#nestedatt--settings--reply_mode--automatic))
- `mention_only` (Attributes) (see [below for nested schema](#nestedatt--settings--reply_mode--mention_only))
- `thread` (Attributes) (see [below for nested schema](#nestedatt--settings--reply_mode--thread))

<a id="nestedatt--settings--reply_mode--always_awake"></a>
### Nested Schema for `settings.reply_mode.always_awake`


<a id="nestedatt--settings--reply_mode--automatic"></a>
### Nested Schema for `settings.reply_mode.automatic`


<a id="nestedatt--settings--reply_mode--mention_only"></a>
### Nested Schema for `settings.reply_mode.mention_only`


<a id="nestedatt--settings--reply_mode--thread"></a>
### Nested Schema for `settings.reply_mode.thread`




<a id="nestedatt--slack"></a>
### Nested Schema for `slack`

Read-Only:

- `workspace_id` (String) Slack's identifier for the workspace, starting with `T`, such as `T0123ABCD`.
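
A sketch of exposing Slack's identifier next to the resource from Example Usage, for example to confirm that `id` points at the workspace you intended. The output name is hypothetical.

```terraform
# Hypothetical output name. The value is Slack's `T` identifier, not the `slws_` one.
output "slack_workspace_id" {
  value = anthropic_beta_claude_tag_slack_workspace.example_beta_claude_tag_slack_workspace.slack.workspace_id
}
```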


<a id="nestedatt--sources"></a>
### Nested Schema for `sources`

Read-Only:

- `enabled` (Attributes) The settings level `enabled` comes from. (see [below for nested schema](#nestedatt--sources--enabled))
- `environment_id` (Attributes) The settings level `environment_id` comes from. (see [below for nested schema](#nestedatt--sources--environment_id))
- `guest_policy` (Attributes) The settings level `guest_policy` comes from. (see [below for nested schema](#nestedatt--sources--guest_policy))
- `instructions` (Attributes List) Every settings level that contributes text to `instructions`, broadest first, in the order their text is joined. Empty when none does. (see [below for nested schema](#nestedatt--sources--instructions))
- `model` (Attributes) The settings level `model` comes from. (see [below for nested schema](#nestedatt--sources--model))
- `reply_mode` (Attributes) The settings level `reply_mode` comes from: the channel when it stores one. With `include_inherited=true` and no stored mode it is `default`. (see [below for nested schema](#nestedatt--sources--reply_mode))
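
A sketch of reading which level supplies `enabled` for the resource from Example Usage. `sources.enabled` names a single level, so only the attribute for that level is non-null; the output name is hypothetical.

```terraform
# Hypothetical output name.
output "enabled_source_level" {
  # At most one attribute of `sources.enabled` is non-null.
  # `one` returns that level's name; `try` yields null if the lookup fails.
  value = try(one([
    for level, detail in anthropic_beta_claude_tag_slack_workspace.example_beta_claude_tag_slack_workspace.sources.enabled :
    level if detail != null
  ]), null)
}
```

The same expression should work for `environment_id`, `guest_policy`, `model` and `reply_mode`. `instructions` is a list, so iterate over its elements first.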

<a id="nestedatt--sources--enabled"></a>
### Nested Schema for `sources.enabled`

Read-Only:

- `default` (Attributes) (see [below for nested schema](#nestedatt--sources--enabled--default))
- `slack_channel` (Attributes) (see [below for nested schema](#nestedatt--sources--enabled--slack_channel))
- `slack_default` (Attributes) (see [below for nested schema](#nestedatt--sources--enabled--slack_default))
- `slack_grid_channel` (Attributes) (see [below for nested schema](#nestedatt--sources--enabled--slack_grid_channel))
- `slack_parent_channel` (Attributes) (see [below for nested schema](#nestedatt--sources--enabled--slack_parent_channel))
- `slack_workspace` (Attributes) (see [below for nested schema](#nestedatt--sources--enabled--slack_workspace))

<a id="nestedatt--sources--enabled--default"></a>
### Nested Schema for `sources.enabled.default`


<a id="nestedatt--sources--enabled--slack_channel"></a>
### Nested Schema for `sources.enabled.slack_channel`

Read-Only:

- `slack_channel_id` (String) The channel's identifier, starting with `slch_`.


<a id="nestedatt--sources--enabled--slack_default"></a>
### Nested Schema for `sources.enabled.slack_default`


<a id="nestedatt--sources--enabled--slack_grid_channel"></a>
### Nested Schema for `sources.enabled.slack_grid_channel`

Read-Only:

- `slack` (Attributes) Slack's own identifiers for the channel under the other workspace that the setting comes from. (see [below for nested schema](#nestedatt--sources--enabled--slack_grid_channel--slack))

<a id="nestedatt--sources--enabled--slack_grid_channel--slack"></a>
### Nested Schema for `sources.enabled.slack_grid_channel.slack`

Read-Only:

- `channel_id` (String) Slack's identifier for the channel, starting with `C` or `G`, such as `C0456EFGH`.
- `workspace_id` (String) Slack's identifier for the workspace the channel is in, starting with `T`, such as `T0123ABCD`.



<a id="nestedatt--sources--enabled--slack_parent_channel"></a>
### Nested Schema for `sources.enabled.slack_parent_channel`

Read-Only:

- `slack_channel_id` (String) The parent channel's identifier, starting with `slch_`.


<a id="nestedatt--sources--enabled--slack_workspace"></a>
### Nested Schema for `sources.enabled.slack_workspace`

Read-Only:

- `slack_workspace_id` (String) The workspace's identifier, starting with `slws_`.



<a id="nestedatt--sources--environment_id"></a>
### Nested Schema for `sources.environment_id`

Read-Only:

- `default` (Attributes) (see [below for nested schema](#nestedatt--sources--environment_id--default))
- `slack_channel` (Attributes) (see [below for nested schema](#nestedatt--sources--environment_id--slack_channel))
- `slack_default` (Attributes) (see [below for nested schema](#nestedatt--sources--environment_id--slack_default))
- `slack_grid_channel` (Attributes) (see [below for nested schema](#nestedatt--sources--environment_id--slack_grid_channel))
- `slack_parent_channel` (Attributes) (see [below for nested schema](#nestedatt--sources--environment_id--slack_parent_channel))
- `slack_workspace` (Attributes) (see [below for nested schema](#nestedatt--sources--environment_id--slack_workspace))

<a id="nestedatt--sources--environment_id--default"></a>
### Nested Schema for `sources.environment_id.default`


<a id="nestedatt--sources--environment_id--slack_channel"></a>
### Nested Schema for `sources.environment_id.slack_channel`

Read-Only:

- `slack_channel_id` (String) The channel's identifier, starting with `slch_`.


<a id="nestedatt--sources--environment_id--slack_default"></a>
### Nested Schema for `sources.environment_id.slack_default`


<a id="nestedatt--sources--environment_id--slack_grid_channel"></a>
### Nested Schema for `sources.environment_id.slack_grid_channel`

Read-Only:

- `slack` (Attributes) Slack's own identifiers for the channel under the other workspace that the setting comes from. (see [below for nested schema](#nestedatt--sources--environment_id--slack_grid_channel--slack))

<a id="nestedatt--sources--environment_id--slack_grid_channel--slack"></a>
### Nested Schema for `sources.environment_id.slack_grid_channel.slack`

Read-Only:

- `channel_id` (String) Slack's identifier for the channel, starting with `C` or `G`, such as `C0456EFGH`.
- `workspace_id` (String) Slack's identifier for the workspace the channel is in, starting with `T`, such as `T0123ABCD`.



<a id="nestedatt--sources--environment_id--slack_parent_channel"></a>
### Nested Schema for `sources.environment_id.slack_parent_channel`

Read-Only:

- `slack_channel_id` (String) The parent channel's identifier, starting with `slch_`.


<a id="nestedatt--sources--environment_id--slack_workspace"></a>
### Nested Schema for `sources.environment_id.slack_workspace`

Read-Only:

- `slack_workspace_id` (String) The workspace's identifier, starting with `slws_`.



<a id="nestedatt--sources--guest_policy"></a>
### Nested Schema for `sources.guest_policy`

Read-Only:

- `default` (Attributes) (see [below for nested schema](#nestedatt--sources--guest_policy--default))
- `slack_channel` (Attributes) (see [below for nested schema](#nestedatt--sources--guest_policy--slack_channel))
- `slack_default` (Attributes) (see [below for nested schema](#nestedatt--sources--guest_policy--slack_default))
- `slack_grid_channel` (Attributes) (see [below for nested schema](#nestedatt--sources--guest_policy--slack_grid_channel))
- `slack_parent_channel` (Attributes) (see [below for nested schema](#nestedatt--sources--guest_policy--slack_parent_channel))
- `slack_workspace` (Attributes) (see [below for nested schema](#nestedatt--sources--guest_policy--slack_workspace))

<a id="nestedatt--sources--guest_policy--default"></a>
### Nested Schema for `sources.guest_policy.default`


<a id="nestedatt--sources--guest_policy--slack_channel"></a>
### Nested Schema for `sources.guest_policy.slack_channel`

Read-Only:

- `slack_channel_id` (String) The channel's identifier, starting with `slch_`.


<a id="nestedatt--sources--guest_policy--slack_default"></a>
### Nested Schema for `sources.guest_policy.slack_default`


<a id="nestedatt--sources--guest_policy--slack_grid_channel"></a>
### Nested Schema for `sources.guest_policy.slack_grid_channel`

Read-Only:

- `slack` (Attributes) Slack's own identifiers for the channel under the other workspace that the setting comes from. (see [below for nested schema](#nestedatt--sources--guest_policy--slack_grid_channel--slack))

<a id="nestedatt--sources--guest_policy--slack_grid_channel--slack"></a>
### Nested Schema for `sources.guest_policy.slack_grid_channel.slack`

Read-Only:

- `channel_id` (String) Slack's identifier for the channel, starting with `C` or `G`, such as `C0456EFGH`.
- `workspace_id` (String) Slack's identifier for the workspace the channel is in, starting with `T`, such as `T0123ABCD`.



<a id="nestedatt--sources--guest_policy--slack_parent_channel"></a>
### Nested Schema for `sources.guest_policy.slack_parent_channel`

Read-Only:

- `slack_channel_id` (String) The parent channel's identifier, starting with `slch_`.


<a id="nestedatt--sources--guest_policy--slack_workspace"></a>
### Nested Schema for `sources.guest_policy.slack_workspace`

Read-Only:

- `slack_workspace_id` (String) The workspace's identifier, starting with `slws_`.



<a id="nestedatt--sources--instructions"></a>
### Nested Schema for `sources.instructions`

Read-Only:

- `default` (Attributes) (see [below for nested schema](#nestedatt--sources--instructions--default))
- `slack_channel` (Attributes) (see [below for nested schema](#nestedatt--sources--instructions--slack_channel))
- `slack_default` (Attributes) (see [below for nested schema](#nestedatt--sources--instructions--slack_default))
- `slack_grid_channel` (Attributes) (see [below for nested schema](#nestedatt--sources--instructions--slack_grid_channel))
- `slack_parent_channel` (Attributes) (see [below for nested schema](#nestedatt--sources--instructions--slack_parent_channel))
- `slack_workspace` (Attributes) (see [below for nested schema](#nestedatt--sources--instructions--slack_workspace))

<a id="nestedatt--sources--instructions--default"></a>
### Nested Schema for `sources.instructions.default`


<a id="nestedatt--sources--instructions--slack_channel"></a>
### Nested Schema for `sources.instructions.slack_channel`

Read-Only:

- `slack_channel_id` (String) The channel's identifier, starting with `slch_`.


<a id="nestedatt--sources--instructions--slack_default"></a>
### Nested Schema for `sources.instructions.slack_default`


<a id="nestedatt--sources--instructions--slack_grid_channel"></a>
### Nested Schema for `sources.instructions.slack_grid_channel`

Read-Only:

- `slack` (Attributes) Slack's own identifiers for the channel under the other workspace that the setting comes from. (see [below for nested schema](#nestedatt--sources--instructions--slack_grid_channel--slack))

<a id="nestedatt--sources--instructions--slack_grid_channel--slack"></a>
### Nested Schema for `sources.instructions.slack_grid_channel.slack`

Read-Only:

- `channel_id` (String) Slack's identifier for the channel, starting with `C` or `G`, such as `C0456EFGH`.
- `workspace_id` (String) Slack's identifier for the workspace the channel is in, starting with `T`, such as `T0123ABCD`.



<a id="nestedatt--sources--instructions--slack_parent_channel"></a>
### Nested Schema for `sources.instructions.slack_parent_channel`

Read-Only:

- `slack_channel_id` (String) The parent channel's identifier, starting with `slch_`.


<a id="nestedatt--sources--instructions--slack_workspace"></a>
### Nested Schema for `sources.instructions.slack_workspace`

Read-Only:

- `slack_workspace_id` (String) The workspace's identifier, starting with `slws_`.



<a id="nestedatt--sources--model"></a>
### Nested Schema for `sources.model`

Read-Only:

- `default` (Attributes) (see [below for nested schema](#nestedatt--sources--model--default))
- `slack_channel` (Attributes) (see [below for nested schema](#nestedatt--sources--model--slack_channel))
- `slack_default` (Attributes) (see [below for nested schema](#nestedatt--sources--model--slack_default))
- `slack_grid_channel` (Attributes) (see [below for nested schema](#nestedatt--sources--model--slack_grid_channel))
- `slack_parent_channel` (Attributes) (see [below for nested schema](#nestedatt--sources--model--slack_parent_channel))
- `slack_workspace` (Attributes) (see [below for nested schema](#nestedatt--sources--model--slack_workspace))

<a id="nestedatt--sources--model--default"></a>
### Nested Schema for `sources.model.default`


<a id="nestedatt--sources--model--slack_channel"></a>
### Nested Schema for `sources.model.slack_channel`

Read-Only:

- `slack_channel_id` (String) The channel's identifier, starting with `slch_`.


<a id="nestedatt--sources--model--slack_default"></a>
### Nested Schema for `sources.model.slack_default`


<a id="nestedatt--sources--model--slack_grid_channel"></a>
### Nested Schema for `sources.model.slack_grid_channel`

Read-Only:

- `slack` (Attributes) Slack's own identifiers for the channel under the other workspace that the setting comes from. (see [below for nested schema](#nestedatt--sources--model--slack_grid_channel--slack))

<a id="nestedatt--sources--model--slack_grid_channel--slack"></a>
### Nested Schema for `sources.model.slack_grid_channel.slack`

Read-Only:

- `channel_id` (String) Slack's identifier for the channel, starting with `C` or `G`, such as `C0456EFGH`.
- `workspace_id` (String) Slack's identifier for the workspace the channel is in, starting with `T`, such as `T0123ABCD`.



<a id="nestedatt--sources--model--slack_parent_channel"></a>
### Nested Schema for `sources.model.slack_parent_channel`

Read-Only:

- `slack_channel_id` (String) The parent channel's identifier, starting with `slch_`.


<a id="nestedatt--sources--model--slack_workspace"></a>
### Nested Schema for `sources.model.slack_workspace`

Read-Only:

- `slack_workspace_id` (String) The workspace's identifier, starting with `slws_`.



<a id="nestedatt--sources--reply_mode"></a>
### Nested Schema for `sources.reply_mode`

Read-Only:

- `default` (Attributes) (see [below for nested schema](#nestedatt--sources--reply_mode--default))
- `slack_channel` (Attributes) (see [below for nested schema](#nestedatt--sources--reply_mode--slack_channel))
- `slack_default` (Attributes) (see [below for nested schema](#nestedatt--sources--reply_mode--slack_default))
- `slack_grid_channel` (Attributes) (see [below for nested schema](#nestedatt--sources--reply_mode--slack_grid_channel))
- `slack_parent_channel` (Attributes) (see [below for nested schema](#nestedatt--sources--reply_mode--slack_parent_channel))
- `slack_workspace` (Attributes) (see [below for nested schema](#nestedatt--sources--reply_mode--slack_workspace))

<a id="nestedatt--sources--reply_mode--default"></a>
### Nested Schema for `sources.reply_mode.default`


<a id="nestedatt--sources--reply_mode--slack_channel"></a>
### Nested Schema for `sources.reply_mode.slack_channel`

Read-Only:

- `slack_channel_id` (String) The channel's identifier, starting with `slch_`.


<a id="nestedatt--sources--reply_mode--slack_default"></a>
### Nested Schema for `sources.reply_mode.slack_default`


<a id="nestedatt--sources--reply_mode--slack_grid_channel"></a>
### Nested Schema for `sources.reply_mode.slack_grid_channel`

Read-Only:

- `slack` (Attributes) Slack's own identifiers for the channel under the other workspace that the setting comes from. (see [below for nested schema](#nestedatt--sources--reply_mode--slack_grid_channel--slack))

<a id="nestedatt--sources--reply_mode--slack_grid_channel--slack"></a>
### Nested Schema for `sources.reply_mode.slack_grid_channel.slack`

Read-Only:

- `channel_id` (String) Slack's identifier for the channel, starting with `C` or `G`, such as `C0456EFGH`.
- `workspace_id` (String) Slack's identifier for the workspace the channel is in, starting with `T`, such as `T0123ABCD`.



<a id="nestedatt--sources--reply_mode--slack_parent_channel"></a>
### Nested Schema for `sources.reply_mode.slack_parent_channel`

Read-Only:

- `slack_channel_id` (String) The parent channel's identifier, starting with `slch_`.


<a id="nestedatt--sources--reply_mode--slack_workspace"></a>
### Nested Schema for `sources.reply_mode.slack_workspace`

Read-Only:

- `slack_workspace_id` (String) The workspace's identifier, starting with `slws_`.

## Import

Import an existing workspace with the [`terraform import` command](https://developer.hashicorp.com/terraform/cli/commands/import), for example:

```shell
terraform import anthropic_beta_claude_tag_slack_workspace.example_beta_claude_tag_slack_workspace '<id>'
```
