---
# generated by https://github.com/hashicorp/terraform-plugin-docs
page_title: "anthropic_beta_deployment Resource - Anthropic"
subcategory: ""
description: |-
  A deployment is a configured instance of an agent. It binds the agent to everything needed to run it autonomously: an environment, credentials, initial events, and an optional schedule.
  Write-only arguments are never stored in Terraform state or shown in plan output, and setting one requires Terraform 1.11 or later. Terraform cannot detect when a write-only value changes, so to send a new value, also change the argument's _wo_version companion.
---

# anthropic_beta_deployment (Resource)

A deployment is a configured instance of an agent. It binds the agent to everything needed to run it autonomously: an environment, credentials, initial events, and an optional schedule.

Write-only arguments are never stored in Terraform state or shown in plan output, and setting one requires Terraform 1.11 or later. Terraform cannot detect when a write-only value changes, so to send a new value, also change the argument's `_wo_version` companion.

## Example Usage

```terraform
resource "anthropic_beta_deployment" "example_beta_deployment" {
  # No version is given, so the latest agent version is pinned at creation.
  agent          = { agent = { id = "agent_011CZkYpogX7uDKUyvBTophP" } }
  environment_id = "env_011CZkZ9X2dpNyB7HsEFoRfW"
  # Sent to each session immediately after it is created.
  initial_events = [
    {
      user_message = {
        content = [
          {
            text = { text = "Compile yesterday's orders into report.md." }
          },
        ]
      }
    },
  ]
  name = "Daily order report"
  # Run at 9am Los Angeles time, Monday through Friday.
  schedule = {
    cron = {
      expression = "0 9 * * 1-5"
      timezone   = "America/Los_Angeles"
    }
  }
}
```

<!-- schema generated by tfplugindocs -->
## Schema

### Required

- `agent` (Attributes) Agent to deploy, given as an `agent` object with the agent's `id` and an optional `version`. The agent must exist and not be archived. (see [below for nested schema](#nestedatt--agent))
- `environment_id` (String) ID of the `environment` defining the container configuration for sessions created from this deployment.
- `initial_events` (Attributes List) Events to send to each session immediately after creation. Minimum 1, maximum 50. (see [below for nested schema](#nestedatt--initial_events))
- `name` (String) Human-readable name for the deployment.

### Optional

- `async_tools` (Attributes) Whether the agent can keep working and respond to messages while its tool calls run. Applies to each session created from this deployment. With `enabled`, the request fails with HTTP 400 if any model the agent can use does not support async tools. A new deployment defaults to `disabled`. Removing this attribute keeps the current value, so set it to `disabled` to turn async tools off. (see [below for nested schema](#nestedatt--async_tools))
- `betas` (List of String) Values to send in the `anthropic-beta` header, in addition to `managed-agents-2026-04-01` (always sent) and the provider's `betas`. Changing only this list updates the resource in place. If the API stops accepting a value, correct the list and run `terraform apply -refresh=false`.
- `budget` (Attributes) Enforced spend ceiling, copied onto each session when the session is created from this deployment. Omit to leave sessions uncapped. The model of the deployment's agent must have a public list price, or the request is rejected. A multiagent roster is re-validated in full each time a run copies the cap, and that check fails closed in the same way. (see [below for nested schema](#nestedatt--budget))
- `description` (String) Description of what the deployment does.
- `metadata` (Map of String) Arbitrary key-value metadata. Maximum 16 pairs, with keys up to 64 characters and values up to 512 characters.
- `resources` (Attributes List) Resources (e.g. repositories, files) to mount into each session's container. Maximum 500. (see [below for nested schema](#nestedatt--resources))
- `schedule` (Attributes) Optional recurring cron schedule. When present, the deployment runs automatically. Both `expression` and `timezone` are required when `schedule` is set. Without `budget`, sessions have no spend cap of their own; a budget applies per session, not across runs. (see [below for nested schema](#nestedatt--schedule))
- `vault_ids` (List of String) Vault IDs for stored credentials the agent can use during sessions created from this deployment. Maximum 50.
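
The simple optional arguments can be combined on one resource. The following is a minimal sketch; the variables `vault_id` and `extra_betas`, the resource label, and the metadata values are hypothetical names introduced for illustration.

```terraform
# Hypothetical input: ID of an existing vault.
variable "vault_id" {
  type = string
}

# Hypothetical input: extra anthropic-beta header values, empty by default.
variable "extra_betas" {
  type    = list(string)
  default = []
}

resource "anthropic_beta_deployment" "with_options" {
  agent          = { agent = { id = "agent_011CZkYpogX7uDKUyvBTophP" } }
  environment_id = "env_011CZkZ9X2dpNyB7HsEFoRfW"
  name           = "Daily order report"
  description    = "Compiles the previous day's orders into a report."

  initial_events = [
    { user_message = { content = [{ text = { text = "Compile yesterday's orders into report.md." } }] } },
  ]

  # Added to managed-agents-2026-04-01 and the provider's betas.
  betas = var.extra_betas

  # Illustrative key-value pairs; every value is a string.
  metadata = {
    team  = "reporting"
    stage = "production"
  }

  # Stored credentials the agent can use in each session.
  vault_ids = [var.vault_id]
}
```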

### Read-Only

- `archived_at` (String) Time the deployment was archived. Null if not archived.
- `created_at` (String) Time the deployment was created.
- `id` (String) Unique identifier for this deployment.
- `paused_reason` (Attributes) Why the deployment is `paused`. Non-null exactly when `status` is `paused`; null otherwise. (see [below for nested schema](#nestedatt--paused_reason))
- `status` (String) Computed status of the deployment: `active` or `paused`. Archived deployments report `active` with `archived_at` set.
Available values: "active", "paused".
- `updated_at` (String) Time the deployment was last updated.

<a id="nestedatt--agent"></a>
### Nested Schema for `agent`

Required:

- `agent` (Attributes) (see [below for nested schema](#nestedatt--agent--agent))

<a id="nestedatt--agent--agent"></a>
### Nested Schema for `agent.agent`

Optional:

- `id` (String) The `agent` ID.
- `version` (Number) The agent version to deploy. If omitted, the deployment pins the latest version when the deployment is created or when `id` changes. Removing this attribute later keeps the current version. To follow new versions, set it to the agent's `version`.
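
Setting `version` explicitly makes the deployed version part of the configuration instead of a value chosen at creation time. This is a minimal sketch, assuming the agent's ID and version are passed in through the hypothetical variables `agent_id` and `agent_version`.

```terraform
# Hypothetical inputs describing the agent to deploy.
variable "agent_id" {
  type = string
}

variable "agent_version" {
  type = number
}

resource "anthropic_beta_deployment" "versioned" {
  agent = {
    agent = {
      id      = var.agent_id
      version = var.agent_version # The deployment uses whichever version is passed in.
    }
  }
  environment_id = "env_011CZkZ9X2dpNyB7HsEFoRfW"
  name           = "Daily order report"

  initial_events = [
    { user_message = { content = [{ text = { text = "Compile yesterday's orders into report.md." } }] } },
  ]
}
```

Passing a fixed number keeps the deployment pinned, while passing the agent's own `version` attribute lets it follow new versions on the next apply.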



<a id="nestedatt--initial_events"></a>
### Nested Schema for `initial_events`

Optional:

- `system_message` (Attributes) (see [below for nested schema](#nestedatt--initial_events--system_message))
- `user_define_outcome` (Attributes) (see [below for nested schema](#nestedatt--initial_events--user_define_outcome))
- `user_message` (Attributes) (see [below for nested schema](#nestedatt--initial_events--user_message))
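
Different event kinds can share one `initial_events` list. In the sketch below, each list element sets one of these attributes; the resource label and message text are illustrative.

```terraform
resource "anthropic_beta_deployment" "with_system_message" {
  agent          = { agent = { id = "agent_011CZkYpogX7uDKUyvBTophP" } }
  environment_id = "env_011CZkZ9X2dpNyB7HsEFoRfW"
  name           = "Daily order report"

  # One event kind per list element.
  initial_events = [
    {
      # The task for the session.
      user_message = {
        content = [{ text = { text = "Compile yesterday's orders into report.md." } }]
      }
    },
    {
      # Text-only system content.
      system_message = {
        content = [{ text = { text = "Write reports in plain Markdown." } }]
      }
    },
  ]
}
```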

<a id="nestedatt--initial_events--system_message"></a>
### Nested Schema for `initial_events.system_message`

Optional:

- `content` (Attributes List) System content blocks to append. Text-only. (see [below for nested schema](#nestedatt--initial_events--system_message--content))

<a id="nestedatt--initial_events--system_message--content"></a>
### Nested Schema for `initial_events.system_message.content`

Required:

- `text` (Attributes) (see [below for nested schema](#nestedatt--initial_events--system_message--content--text))

<a id="nestedatt--initial_events--system_message--content--text"></a>
### Nested Schema for `initial_events.system_message.content.text`

Optional:

- `text` (String) The text content.




<a id="nestedatt--initial_events--user_define_outcome"></a>
### Nested Schema for `initial_events.user_define_outcome`

Optional:

- `description` (String) What the agent should produce. This is the task specification.
- `max_iterations` (Number) Number of evaluation-and-revision cycles to attempt before giving up. Default 3, maximum 20.
- `rubric` (Attributes) How to grade the outcome. Text or file reference. (see [below for nested schema](#nestedatt--initial_events--user_define_outcome--rubric))
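
An outcome pairs a task description with a rubric for grading it. This is a minimal sketch using an inline text rubric; it assumes `rubric` sets either `text` or `file` but not both, and the resource label and rubric wording are illustrative.

```terraform
resource "anthropic_beta_deployment" "with_outcome" {
  agent          = { agent = { id = "agent_011CZkYpogX7uDKUyvBTophP" } }
  environment_id = "env_011CZkZ9X2dpNyB7HsEFoRfW"
  name           = "Daily order report"

  initial_events = [
    {
      user_define_outcome = {
        description    = "Compile yesterday's orders into report.md."
        max_iterations = 5 # Above the default of 3, below the maximum of 20.
        rubric = {
          # Assumption: only one rubric form is set. The criteria are illustrative.
          text = {
            content = <<-EOT
              - report.md exists.
              - Every order from yesterday appears exactly once.
            EOT
          }
        }
      }
    },
  ]
}
```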

<a id="nestedatt--initial_events--user_define_outcome--rubric"></a>
### Nested Schema for `initial_events.user_define_outcome.rubric`

Optional:

- `file` (Attributes) (see [below for nested schema](#nestedatt--initial_events--user_define_outcome--rubric--file))
- `text` (Attributes) (see [below for nested schema](#nestedatt--initial_events--user_define_outcome--rubric--text))

<a id="nestedatt--initial_events--user_define_outcome--rubric--file"></a>
### Nested Schema for `initial_events.user_define_outcome.rubric.file`

Optional:

- `file_id` (String) ID of the rubric file.


<a id="nestedatt--initial_events--user_define_outcome--rubric--text"></a>
### Nested Schema for `initial_events.user_define_outcome.rubric.text`

Optional:

- `content` (String) Rubric content, as plain text or Markdown; the grader treats it as freeform text. Maximum 262144 characters.




<a id="nestedatt--initial_events--user_message"></a>
### Nested Schema for `initial_events.user_message`

Optional:

- `content` (Attributes List) Array of content blocks for the user message. (see [below for nested schema](#nestedatt--initial_events--user_message--content))

<a id="nestedatt--initial_events--user_message--content"></a>
### Nested Schema for `initial_events.user_message.content`

Optional:

- `document` (Attributes) (see [below for nested schema](#nestedatt--initial_events--user_message--content--document))
- `image` (Attributes) (see [below for nested schema](#nestedatt--initial_events--user_message--content--image))
- `text` (Attributes) (see [below for nested schema](#nestedatt--initial_events--user_message--content--text))

<a id="nestedatt--initial_events--user_message--content--document"></a>
### Nested Schema for `initial_events.user_message.content.document`

Optional:

- `context` (String) Additional context about the document for the model.
- `source` (Attributes) The source of the document data. (see [below for nested schema](#nestedatt--initial_events--user_message--content--document--source))
- `title` (String) The title of the document.

<a id="nestedatt--initial_events--user_message--content--document--source"></a>
### Nested Schema for `initial_events.user_message.content.document.source`

Optional:

- `base64` (Attributes) (see [below for nested schema](#nestedatt--initial_events--user_message--content--document--source--base64))
- `file` (Attributes) (see [below for nested schema](#nestedatt--initial_events--user_message--content--document--source--file))
- `text` (Attributes) (see [below for nested schema](#nestedatt--initial_events--user_message--content--document--source--text))
- `url` (Attributes) (see [below for nested schema](#nestedatt--initial_events--user_message--content--document--source--url))
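
A local document can be sent inline through the `base64` source. The sketch below assumes that `source` sets exactly one of these attributes and that a hypothetical file `template.pdf` sits in the module directory; `filebase64` is Terraform's built-in function for reading a file as Base64.

```terraform
resource "anthropic_beta_deployment" "with_document" {
  agent          = { agent = { id = "agent_011CZkYpogX7uDKUyvBTophP" } }
  environment_id = "env_011CZkZ9X2dpNyB7HsEFoRfW"
  name           = "Daily order report"

  initial_events = [
    {
      user_message = {
        content = [
          {
            document = {
              title   = "Report template"
              context = "Layout to follow for the daily report."
              source = {
                base64 = {
                  # Hypothetical local file, read and Base64-encoded by Terraform.
                  data       = filebase64("${path.module}/template.pdf")
                  media_type = "application/pdf"
                }
              }
            }
          },
          { text = { text = "Compile yesterday's orders using this template." } },
        ]
      }
    },
  ]
}
```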

<a id="nestedatt--initial_events--user_message--content--document--source--base64"></a>
### Nested Schema for `initial_events.user_message.content.document.source.base64`

Optional:

- `data` (String) Base64-encoded document data.
- `media_type` (String) MIME type of the document (e.g., "application/pdf").


<a id="nestedatt--initial_events--user_message--content--document--source--file"></a>
### Nested Schema for `initial_events.user_message.content.document.source.file`

Optional:

- `file_id` (String) ID of a previously uploaded file.


<a id="nestedatt--initial_events--user_message--content--document--source--text"></a>
### Nested Schema for `initial_events.user_message.content.document.source.text`

Optional:

- `data` (String) The plain text content.


<a id="nestedatt--initial_events--user_message--content--document--source--url"></a>
### Nested Schema for `initial_events.user_message.content.document.source.url`

Optional:

- `url` (String) URL of the document to fetch.




<a id="nestedatt--initial_events--user_message--content--image"></a>
### Nested Schema for `initial_events.user_message.content.image`

Optional:

- `source` (Attributes) The source of the image data. (see [below for nested schema](#nestedatt--initial_events--user_message--content--image--source))

<a id="nestedatt--initial_events--user_message--content--image--source"></a>
### Nested Schema for `initial_events.user_message.content.image.source`

Optional:

- `base64` (Attributes) (see [below for nested schema](#nestedatt--initial_events--user_message--content--image--source--base64))
- `file` (Attributes) (see [below for nested schema](#nestedatt--initial_events--user_message--content--image--source--file))
- `url` (Attributes) (see [below for nested schema](#nestedatt--initial_events--user_message--content--image--source--url))
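
An image can be referenced by URL instead of being embedded in the configuration. This is a minimal sketch, assuming `source` sets exactly one of these attributes; the URL and resource label are hypothetical.

```terraform
resource "anthropic_beta_deployment" "with_image" {
  agent          = { agent = { id = "agent_011CZkYpogX7uDKUyvBTophP" } }
  environment_id = "env_011CZkZ9X2dpNyB7HsEFoRfW"
  name           = "Daily order report"

  initial_events = [
    {
      user_message = {
        content = [
          # Hypothetical URL of the image to fetch.
          { image = { source = { url = { url = "https://example.com/chart.png" } } } },
          { text = { text = "Match the style of this chart in report.md." } },
        ]
      }
    },
  ]
}
```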

<a id="nestedatt--initial_events--user_message--content--image--source--base64"></a>
### Nested Schema for `initial_events.user_message.content.image.source.base64`

Optional:

- `data` (String) Base64-encoded image data.
- `media_type` (String) MIME type of the image (e.g., "image/png", "image/jpeg", "image/gif", "image/webp").


<a id="nestedatt--initial_events--user_message--content--image--source--file"></a>
### Nested Schema for `initial_events.user_message.content.image.source.file`

Optional:

- `file_id` (String) ID of a previously uploaded file.


<a id="nestedatt--initial_events--user_message--content--image--source--url"></a>
### Nested Schema for `initial_events.user_message.content.image.source.url`

Optional:

- `url` (String) URL of the image to fetch.




<a id="nestedatt--initial_events--user_message--content--text"></a>
### Nested Schema for `initial_events.user_message.content.text`

Optional:

- `text` (String) The text content.





<a id="nestedatt--async_tools"></a>
### Nested Schema for `async_tools`

Optional:

- `disabled` (Attributes) (see [below for nested schema](#nestedatt--async_tools--disabled))
- `enabled` (Attributes) (see [below for nested schema](#nestedatt--async_tools--enabled))
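
Neither option has attributes of its own, so this minimal sketch assumes that an empty object selects one; the resource label is hypothetical.

```terraform
resource "anthropic_beta_deployment" "async" {
  agent          = { agent = { id = "agent_011CZkYpogX7uDKUyvBTophP" } }
  environment_id = "env_011CZkZ9X2dpNyB7HsEFoRfW"
  name           = "Daily order report"

  initial_events = [
    { user_message = { content = [{ text = { text = "Compile yesterday's orders into report.md." } }] } },
  ]

  # Assumption: an empty object selects the option.
  # To turn async tools off later, use { disabled = {} } rather than deleting this line.
  async_tools = { enabled = {} }
}
```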

<a id="nestedatt--async_tools--disabled"></a>
### Nested Schema for `async_tools.disabled`


<a id="nestedatt--async_tools--enabled"></a>
### Nested Schema for `async_tools.enabled`



<a id="nestedatt--budget"></a>
### Nested Schema for `budget`

Required:

- `limit` (Attributes) (see [below for nested schema](#nestedatt--budget--limit))

<a id="nestedatt--budget--limit"></a>
### Nested Schema for `budget.limit`

Optional:

- `max_list_cost` (Attributes) Maximum list cost the session may accrue. List price is used regardless of any negotiated discount, so the cap takes effect at or before the point where the actual charge reaches this amount. (see [below for nested schema](#nestedatt--budget--limit--max_list_cost))

<a id="nestedatt--budget--limit--max_list_cost"></a>
### Nested Schema for `budget.limit.max_list_cost`

Required:

- `amount` (String) Amount in minor units of the currency, as an integer decimal string with no leading zeros: "2500" is $25.00 and "50" is fifty cents. It is a string rather than a number so that no floating-point rounding is ever applied.
- `currency` (String) Uppercase ISO-4217 currency code. `USD` is the only currency currently supported; the accepted set is closed and grows only when a new currency is priced.
Available values: "USD".
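
Because `amount` is in minor units, a dollar figure has to be multiplied by 100 and converted to a string. The following is a minimal sketch; the local value `session_cap_usd` and the resource label are hypothetical.

```terraform
locals {
  session_cap_usd = 25 # Hypothetical per-session cap in whole dollars.
}

resource "anthropic_beta_deployment" "capped" {
  agent          = { agent = { id = "agent_011CZkYpogX7uDKUyvBTophP" } }
  environment_id = "env_011CZkZ9X2dpNyB7HsEFoRfW"
  name           = "Daily order report"

  initial_events = [
    { user_message = { content = [{ text = { text = "Compile yesterday's orders into report.md." } }] } },
  ]

  budget = {
    limit = {
      max_list_cost = {
        amount   = tostring(local.session_cap_usd * 100) # Dollars to cents: "2500".
        currency = "USD"
      }
    }
  }
}
```

Since the cap is per session, five runs with this budget could together accrue up to five times that amount.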




<a id="nestedatt--resources"></a>
### Nested Schema for `resources`

Optional:

- `file` (Attributes) (see [below for nested schema](#nestedatt--resources--file))
- `github_repository` (Attributes) (see [below for nested schema](#nestedatt--resources--github_repository))
- `memory_store` (Attributes) (see [below for nested schema](#nestedatt--resources--memory_store))

<a id="nestedatt--resources--file"></a>
### Nested Schema for `resources.file`

Optional:

- `file_id` (String) ID of a previously uploaded file.
- `mount_path` (String) Mount path in the container. Defaults to `/mnt/session/uploads/<file_id>`.
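
Setting `mount_path` gives the agent a predictable location to read from instead of one derived from the file ID. This is a minimal sketch; the variable `orders_file_id`, the path, and the resource label are hypothetical.

```terraform
# Hypothetical input: ID of a previously uploaded file.
variable "orders_file_id" {
  type = string
}

resource "anthropic_beta_deployment" "with_file" {
  agent          = { agent = { id = "agent_011CZkYpogX7uDKUyvBTophP" } }
  environment_id = "env_011CZkZ9X2dpNyB7HsEFoRfW"
  name           = "Daily order report"

  initial_events = [
    { user_message = { content = [{ text = { text = "Summarize /mnt/session/uploads/orders.csv." } }] } },
  ]

  resources = [
    {
      file = {
        file_id    = var.orders_file_id
        mount_path = "/mnt/session/uploads/orders.csv" # Hypothetical path overriding the default.
      }
    },
  ]
}
```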


<a id="nestedatt--resources--github_repository"></a>
### Nested Schema for `resources.github_repository`

Optional:

- `authorization_token_wo` (String, Sensitive, [Write-only](https://developer.hashicorp.com/terraform/language/resources/ephemeral#write-only-arguments)) GitHub authorization token used to clone the repository. Required for private repositories; optional for public ones.
- `authorization_token_wo_version` (Number) Terraform never stores `authorization_token_wo`, so it cannot tell when the value changes. Set this to any number and change it whenever `authorization_token_wo` changes: a change sends the configured `authorization_token_wo` to the API in an in-place update. The version number itself is not sent to the API.
- `checkout` (Attributes) Branch or commit to check out. Defaults to the repository's default branch. (see [below for nested schema](#nestedatt--resources--github_repository--checkout))
- `mount_path` (String) Mount path in the container. Defaults to `/workspace/<repo-name>`.
- `url` (String) GitHub URL of the repository.
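
The write-only token and its version number work as a pair. The following is a minimal sketch for a private repository; the variables `github_token` and `github_token_version`, the repository URL, the branch name, and the resource label are hypothetical.

```terraform
terraform {
  required_version = ">= 1.11" # Needed for write-only arguments.
}

# Hypothetical input: the GitHub token used to clone the repository.
variable "github_token" {
  type      = string
  sensitive = true
}

# Hypothetical input: change this number whenever the token is rotated.
variable "github_token_version" {
  type    = number
  default = 1
}

resource "anthropic_beta_deployment" "with_repository" {
  agent          = { agent = { id = "agent_011CZkYpogX7uDKUyvBTophP" } }
  environment_id = "env_011CZkZ9X2dpNyB7HsEFoRfW"
  name           = "Daily order report"

  initial_events = [
    { user_message = { content = [{ text = { text = "Compile yesterday's orders into report.md." } }] } },
  ]

  resources = [
    {
      github_repository = {
        url                            = "https://github.com/example-org/example-repo" # Hypothetical.
        authorization_token_wo         = var.github_token
        authorization_token_wo_version = var.github_token_version
        checkout                       = { branch = { name = "main" } } # Hypothetical branch.
      }
    },
  ]
}
```

To rotate the token, supply the new `github_token` and a different `github_token_version` in the same apply; changing the token alone is not detected.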

<a id="nestedatt--resources--github_repository--checkout"></a>
### Nested Schema for `resources.github_repository.checkout`

Optional:

- `branch` (Attributes) (see [below for nested schema](#nestedatt--resources--github_repository--checkout--branch))
- `commit` (Attributes) (see [below for nested schema](#nestedatt--resources--github_repository--checkout--commit))

<a id="nestedatt--resources--github_repository--checkout--branch"></a>
### Nested Schema for `resources.github_repository.checkout.branch`

Optional:

- `name` (String) Branch name to check out.


<a id="nestedatt--resources--github_repository--checkout--commit"></a>
### Nested Schema for `resources.github_repository.checkout.commit`

Optional:

- `sha` (String) Full commit SHA to check out.




<a id="nestedatt--resources--memory_store"></a>
### Nested Schema for `resources.memory_store`

Optional:

- `access` (String) Access mode for the mounted store. Defaults to `read_write`; `read_only` mounts the store as a read-only filesystem.
Available values: "read_write", "read_only".
- `instructions` (String) Per-attachment guidance for the agent on how to use this store. Rendered into the memory section of the system prompt. Maximum 4096 characters.
- `memory_store_id` (String) The memory store ID (`memstore_...`). Must belong to the caller's organization and workspace.
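
A store that sessions should consult but not modify can be mounted read-only. This is a minimal sketch; the variable `memory_store_id`, the instruction text, and the resource label are hypothetical.

```terraform
# Hypothetical input: a memory store in the caller's organization and workspace.
variable "memory_store_id" {
  type = string
}

resource "anthropic_beta_deployment" "with_memory" {
  agent          = { agent = { id = "agent_011CZkYpogX7uDKUyvBTophP" } }
  environment_id = "env_011CZkZ9X2dpNyB7HsEFoRfW"
  name           = "Daily order report"

  initial_events = [
    { user_message = { content = [{ text = { text = "Compile yesterday's orders into report.md." } }] } },
  ]

  resources = [
    {
      memory_store = {
        memory_store_id = var.memory_store_id
        access          = "read_only" # Overrides the read_write default.
        instructions    = "Check this store for reporting conventions before writing."
      }
    },
  ]
}
```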



<a id="nestedatt--schedule"></a>
### Nested Schema for `schedule`

Required:

- `cron` (Attributes) (see [below for nested schema](#nestedatt--schedule--cron))

<a id="nestedatt--schedule--cron"></a>
### Nested Schema for `schedule.cron`

Optional:

- `expression` (String) Required when `schedule` is set. 5-field POSIX cron expression: minute hour day-of-month month day-of-week (e.g., "0 9 * * 1-5" for weekdays at 9am). Day-of-week is 0-7, where 0 and 7 both mean Sunday. Extended cron syntax (seconds or year fields, and the special characters `L`, `W`, `#`, and `?`) is not supported, nor are predefined shortcuts such as `@daily`.
- `timezone` (String) Required when `schedule` is set. IANA timezone identifier (e.g., "America/Los_Angeles", "UTC"). Validated against the IANA timezone database.

Read-Only:

- `last_run_at` (String) Time the most recent scheduled run actually started. Null until one completes; preserved after the deployment is archived. Manual runs do not update this.
- `upcoming_runs_at` (List of String) Up to 5 timestamps of upcoming cron occurrences. Non-empty for active and paused deployments (for a paused deployment, it reflects what the schedule would do if unpaused); empty once the deployment is archived (`archived_at` set). Each run is offset by a small per-schedule jitter, so it starts at or shortly after its listed time.
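
Exposing `upcoming_runs_at` as an output is one way to check that an expression and timezone mean what was intended. The following is a minimal sketch; the resource label, output name, and weekly schedule are hypothetical.

```terraform
resource "anthropic_beta_deployment" "weekly" {
  agent          = { agent = { id = "agent_011CZkYpogX7uDKUyvBTophP" } }
  environment_id = "env_011CZkZ9X2dpNyB7HsEFoRfW"
  name           = "Weekly order report"

  initial_events = [
    { user_message = { content = [{ text = { text = "Compile last week's orders into report.md." } }] } },
  ]

  schedule = {
    cron = {
      expression = "30 6 * * 1" # Minute 30, hour 6, any day of month, any month, Monday.
      timezone   = "UTC"
    }
  }
}

# Hypothetical output: the next scheduled times, before jitter is applied.
output "weekly_upcoming_runs" {
  value = anthropic_beta_deployment.weekly.schedule.cron.upcoming_runs_at
}
```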



<a id="nestedatt--paused_reason"></a>
### Nested Schema for `paused_reason`

Read-Only:

- `error` (Attributes) (see [below for nested schema](#nestedatt--paused_reason--error))
- `manual` (Attributes) (see [below for nested schema](#nestedatt--paused_reason--manual))

<a id="nestedatt--paused_reason--error"></a>
### Nested Schema for `paused_reason.error`

Read-Only:

- `error` (Attributes) The failed run's error. (see [below for nested schema](#nestedatt--paused_reason--error--error))

<a id="nestedatt--paused_reason--error--error"></a>
### Nested Schema for `paused_reason.error.error`

Read-Only:

- `agent_archived_error` (Attributes) (see [below for nested schema](#nestedatt--paused_reason--error--error--agent_archived_error))
- `environment_archived_error` (Attributes) (see [below for nested schema](#nestedatt--paused_reason--error--error--environment_archived_error))
- `environment_not_found_error` (Attributes) (see [below for nested schema](#nestedatt--paused_reason--error--error--environment_not_found_error))
- `file_not_found_error` (Attributes) (see [below for nested schema](#nestedatt--paused_reason--error--error--file_not_found_error))
- `mcp_egress_blocked_error` (Attributes) (see [below for nested schema](#nestedatt--paused_reason--error--error--mcp_egress_blocked_error))
- `memory_store_archived_error` (Attributes) (see [below for nested schema](#nestedatt--paused_reason--error--error--memory_store_archived_error))
- `organization_disabled_error` (Attributes) (see [below for nested schema](#nestedatt--paused_reason--error--error--organization_disabled_error))
- `self_hosted_resources_unsupported_error` (Attributes) (see [below for nested schema](#nestedatt--paused_reason--error--error--self_hosted_resources_unsupported_error))
- `session_resource_not_found_error` (Attributes) (see [below for nested schema](#nestedatt--paused_reason--error--error--session_resource_not_found_error))
- `skill_not_found_error` (Attributes) (see [below for nested schema](#nestedatt--paused_reason--error--error--skill_not_found_error))
- `unknown_error` (Attributes) (see [below for nested schema](#nestedatt--paused_reason--error--error--unknown_error))
- `vault_archived_error` (Attributes) (see [below for nested schema](#nestedatt--paused_reason--error--error--vault_archived_error))
- `vault_not_found_error` (Attributes) (see [below for nested schema](#nestedatt--paused_reason--error--error--vault_not_found_error))
- `workspace_archived_error` (Attributes) (see [below for nested schema](#nestedatt--paused_reason--error--error--workspace_archived_error))

<a id="nestedatt--paused_reason--error--error--agent_archived_error"></a>
### Nested Schema for `paused_reason.error.error.agent_archived_error`


<a id="nestedatt--paused_reason--error--error--environment_archived_error"></a>
### Nested Schema for `paused_reason.error.error.environment_archived_error`


<a id="nestedatt--paused_reason--error--error--environment_not_found_error"></a>
### Nested Schema for `paused_reason.error.error.environment_not_found_error`


<a id="nestedatt--paused_reason--error--error--file_not_found_error"></a>
### Nested Schema for `paused_reason.error.error.file_not_found_error`


<a id="nestedatt--paused_reason--error--error--mcp_egress_blocked_error"></a>
### Nested Schema for `paused_reason.error.error.mcp_egress_blocked_error`


<a id="nestedatt--paused_reason--error--error--memory_store_archived_error"></a>
### Nested Schema for `paused_reason.error.error.memory_store_archived_error`


<a id="nestedatt--paused_reason--error--error--organization_disabled_error"></a>
### Nested Schema for `paused_reason.error.error.organization_disabled_error`


<a id="nestedatt--paused_reason--error--error--self_hosted_resources_unsupported_error"></a>
### Nested Schema for `paused_reason.error.error.self_hosted_resources_unsupported_error`


<a id="nestedatt--paused_reason--error--error--session_resource_not_found_error"></a>
### Nested Schema for `paused_reason.error.error.session_resource_not_found_error`


<a id="nestedatt--paused_reason--error--error--skill_not_found_error"></a>
### Nested Schema for `paused_reason.error.error.skill_not_found_error`


<a id="nestedatt--paused_reason--error--error--unknown_error"></a>
### Nested Schema for `paused_reason.error.error.unknown_error`


<a id="nestedatt--paused_reason--error--error--vault_archived_error"></a>
### Nested Schema for `paused_reason.error.error.vault_archived_error`


<a id="nestedatt--paused_reason--error--error--vault_not_found_error"></a>
### Nested Schema for `paused_reason.error.error.vault_not_found_error`


<a id="nestedatt--paused_reason--error--error--workspace_archived_error"></a>
### Nested Schema for `paused_reason.error.error.workspace_archived_error`




<a id="nestedatt--paused_reason--manual"></a>
### Nested Schema for `paused_reason.manual`

## Import

Import is supported using the [`terraform import` command](https://developer.hashicorp.com/terraform/cli/commands/import), for example:

```shell
terraform import anthropic_beta_deployment.example_beta_deployment '<deployment_id>'
```
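
Terraform 1.5 and later can also express an import declaratively. This is a minimal sketch, assuming the resource accepts the same deployment ID in an `import` block as it does on the command line; `<deployment_id>` is a placeholder to replace.

```terraform
# Assumption: the ID format matches the one used by `terraform import`.
import {
  to = anthropic_beta_deployment.example_beta_deployment
  id = "<deployment_id>"
}
```

With this form the import appears in `terraform plan` and can be reviewed before it is applied.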
