---
# generated by https://github.com/hashicorp/terraform-plugin-docs
page_title: "anthropic_beta_environment Resource - Anthropic"
subcategory: ""
description: |-
  Unified Environment resource for both cloud and self-hosted environments.
---

# anthropic_beta_environment (Resource)

Unified Environment resource for both cloud and self-hosted environments.

## Example Usage

```terraform
resource "anthropic_beta_environment" "example_beta_environment" {
  name = "python-data-analysis"
  config = {
    cloud = {
      networking = {
        limited = {
          allow_package_managers = true
          allowed_hosts          = ["api.example.com"]
        }
      }
      packages = { pip = ["pandas", "numpy"] }
    }
  }
  description = "Python environment with data-analysis packages."
}
```

<!-- schema generated by tfplugindocs -->
## Schema

### Required

- `name` (String) Human-readable name for the environment

### Optional

- `betas` (List of String) Values to send in the `anthropic-beta` header, in addition to `managed-agents-2026-04-01` (always sent) and the provider's `betas`. Changing only this list updates the resource in place. If the API stops accepting a value, correct the list and run `terraform apply -refresh=false`.
- `config` (Attributes) Environment configuration (see [below for nested schema](#nestedatt--config))
- `deletion_protection` (Boolean) Whether Terraform refuses to destroy or replace the environment, since either operation deletes it. Defaults to `true`. To destroy or replace the environment, set this to `false` and apply that change first.
- `description` (String) Optional description of the environment
- `metadata` (Map of String) User-provided metadata key-value pairs
- `scope` (String) Visibility scope for the environment. `organization` makes the environment visible to all accounts, while `account` restricts visibility to the owning account. API organizations support only `organization` and reject `account`. If not specified, the default depends on the organization type.
Available values: "organization", "account".
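
A minimal sketch of how these optional arguments might be combined, including the first step of removing an environment. It assumes the provider is already configured; the resource label, the `extra_betas` variable, the environment name, and the metadata entries are hypothetical.

```terraform
# Hypothetical variable: extra values for the `anthropic-beta` header.
# A null value is equivalent to omitting the argument.
variable "extra_betas" {
  type    = list(string)
  default = null
}

resource "anthropic_beta_environment" "scratch" {
  name  = "scratch-environment" # hypothetical name
  scope = "organization"        # the only value API organizations accept
  betas = var.extra_betas

  # Hypothetical key-value pairs.
  metadata = {
    team = "data-platform"
  }

  # Apply this change on its own before destroying or replacing the resource.
  deletion_protection = false
}
```

Under this sketch, removal takes two runs: `terraform apply` to record `deletion_protection = false`, then `terraform destroy`.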

### Read-Only

- `archived_at` (String) RFC 3339 timestamp of when the environment was archived, or null if it is not archived
- `created_at` (String) RFC 3339 timestamp of when the environment was created
- `id` (String) Environment identifier (e.g., `env_...`)
- `updated_at` (String) RFC 3339 timestamp of when the environment was last updated
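
Read-only attributes can be referenced like those of any other resource. One possible way to expose them, assuming the `example_beta_environment` resource from Example Usage (the output names are hypothetical):

```terraform
# Hypothetical output: the environment identifier.
output "environment_id" {
  value = anthropic_beta_environment.example_beta_environment.id
}

# Hypothetical output: true once `archived_at` holds a timestamp.
output "environment_is_archived" {
  value = anthropic_beta_environment.example_beta_environment.archived_at != null
}
```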

<a id="nestedatt--config"></a>
### Nested Schema for `config`

Optional:

- `cloud` (Attributes) Configuration for a cloud environment (see [below for nested schema](#nestedatt--config--cloud))
- `self_hosted` (Attributes) Configuration for a self-hosted environment (see [below for nested schema](#nestedatt--config--self_hosted))

<a id="nestedatt--config--cloud"></a>
### Nested Schema for `config.cloud`

Optional:

- `networking` (Attributes) Network configuration policy. Omit on update to preserve the existing value. (see [below for nested schema](#nestedatt--config--cloud--networking))
- `packages` (Attributes) Package manager configuration. Under `limited` networking, requires `networking.allow_package_managers` to be `true`. Omit on update to preserve the existing value. (see [below for nested schema](#nestedatt--config--cloud--packages))

<a id="nestedatt--config--cloud--networking"></a>
### Nested Schema for `config.cloud.networking`

Optional:

- `limited` (Attributes) Network policy that limits outbound access to the destinations you allow (see [below for nested schema](#nestedatt--config--cloud--networking--limited))
- `unrestricted` (Attributes) Network policy with unrestricted access (see [below for nested schema](#nestedatt--config--cloud--networking--unrestricted))

<a id="nestedatt--config--cloud--networking--limited"></a>
### Nested Schema for `config.cloud.networking.limited`

Optional:

- `allow_mcp_servers` (Boolean) Permits outbound access to MCP server endpoints configured on the agent, in addition to the hosts listed in `allowed_hosts`. Defaults to `false`.
Removing it from the configuration keeps the current value.
- `allow_package_managers` (Boolean) Permits outbound access to public package registries (PyPI, npm, etc.), in addition to the hosts listed in `allowed_hosts`. Defaults to `false` on creation. Must be `true` when `packages` is specified.
Removing it from the configuration keeps the current value.
- `allowed_hosts` (List of String) Domains the container can reach.
Removing it from the configuration keeps the current value.
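
Because removing one of these attributes keeps its current value, revoking access likely means setting the attribute explicitly rather than deleting the line. A minimal sketch, where the resource label and environment name are hypothetical and `api.example.com` is the host from Example Usage:

```terraform
resource "anthropic_beta_environment" "locked_down" {
  name = "locked-down" # hypothetical name
  config = {
    cloud = {
      networking = {
        limited = {
          # Set to false explicitly: deleting these lines would keep
          # whatever values the environment currently has.
          allow_mcp_servers      = false
          allow_package_managers = false

          # State the full list of domains the container may reach.
          allowed_hosts = ["api.example.com"]
        }
      }
    }
  }
}
```

Keeping all three attributes in the configuration also makes the effective policy readable without inspecting state.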


<a id="nestedatt--config--cloud--networking--unrestricted"></a>
### Nested Schema for `config.cloud.networking.unrestricted`
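
The schema lists no attributes here, so selecting this policy presumably means assigning an empty object. A minimal sketch under that assumption, with a hypothetical resource label and environment name:

```terraform
resource "anthropic_beta_environment" "open_network" {
  name = "open-network" # hypothetical name
  config = {
    cloud = {
      networking = {
        # Assumption: an empty object selects the unrestricted policy.
        unrestricted = {}
      }
    }
  }
}
```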



<a id="nestedatt--config--cloud--packages"></a>
### Nested Schema for `config.cloud.packages`

Optional:

- `apt` (List of String) Ubuntu/Debian packages to install
- `cargo` (List of String) Rust packages to install
- `gem` (List of String) Ruby packages to install
- `go` (List of String) Go packages to install
- `npm` (List of String) Node.js packages to install
- `pip` (List of String) Python packages to install
- `type` (String) Package configuration type
Available values: "packages".
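
Several package managers can be listed side by side. A sketch of one such configuration under `limited` networking, where the resource label, the environment name, and the `apt` and `npm` package choices are illustrative assumptions:

```terraform
resource "anthropic_beta_environment" "polyglot" {
  name = "polyglot-tools" # hypothetical name
  config = {
    cloud = {
      networking = {
        limited = {
          # Required whenever `packages` is specified under limited networking.
          allow_package_managers = true
        }
      }
      packages = {
        apt = ["curl"]       # illustrative Ubuntu/Debian package
        npm = ["typescript"] # illustrative Node.js package
        pip = ["pandas", "numpy"]
      }
    }
  }
}
```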



<a id="nestedatt--config--self_hosted"></a>
### Nested Schema for `config.self_hosted`
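
The schema lists no attributes for `self_hosted`, so an empty object is presumably enough to choose this environment type. A minimal sketch under that assumption, with a hypothetical resource label, name, and description:

```terraform
resource "anthropic_beta_environment" "self_hosted_example" {
  name        = "self-hosted-runner"       # hypothetical name
  description = "Self-hosted environment." # hypothetical description
  config = {
    # Assumption: an empty object selects the self-hosted type.
    self_hosted = {}
  }
}
```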

## Import

Import an existing environment by its ID with the [`terraform import` command](https://developer.hashicorp.com/terraform/cli/commands/import), for example:

```shell
terraform import anthropic_beta_environment.example_beta_environment '<environment_id>'
```
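
In Terraform 1.5 and later, the same import can likely be declared in configuration with an `import` block. A minimal sketch, assuming the `example_beta_environment` resource from Example Usage is already defined and `<environment_id>` is replaced with a real identifier:

```terraform
import {
  # Resource address that the existing environment is imported into.
  to = anthropic_beta_environment.example_beta_environment

  # Placeholder: replace with the ID of the existing environment.
  id = "<environment_id>"
}
```

With this form, `terraform plan` previews the import before `terraform apply` writes it to state.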
