---
# generated by https://github.com/hashicorp/terraform-plugin-docs
page_title: "anthropic_beta_external_storage Resource - Anthropic"
subcategory: ""
description: |-
  A storage bucket in your organization's own cloud account. Anthropic writes inference data to the bucket from each workspace the storage is attached to.
  This resource requires an organization-level credential. The API returns a 404 if Anthropic has not enabled External Storage for your organization.
  Creating the resource also activates the storage. Anthropic checks the bucket at activation, so set up the bucket and Anthropic's access to it first. If a check fails, the apply fails and shows the failed checks, and the next apply replaces the storage. Access to a Google Cloud Storage bucket takes effect 10 minutes after it is granted. Terraform doesn't activate storage that it imports. To use the storage, attach it to a workspace with inference_data_privacy on anthropic_beta_workspace.
  The API refuses to delete storage that is in use. In that case a destroy, or a change that replaces the storage, fails with the API's message, and Terraform keeps the storage in its state. On draining storage, a refused delete can still start a removal that cannot be undone: status.draining.removal_started is then true, and another destroy finishes the removal.
---

# anthropic_beta_external_storage (Resource)

A storage bucket in your organization's own cloud account. Anthropic writes inference data to the bucket from each workspace the storage is attached to.

This resource requires an organization-level credential. The API returns a 404 if Anthropic has not enabled External Storage for your organization.

Creating the resource also activates the storage. Anthropic checks the bucket at activation, so set up the bucket and Anthropic's access to it first. If a check fails, the apply fails and shows the failed checks, and the next apply replaces the storage. Access to a Google Cloud Storage bucket takes effect 10 minutes after it is granted. Terraform doesn't activate storage that it imports. To use the storage, attach it to a workspace with `inference_data_privacy` on `anthropic_beta_workspace`.

The API refuses to delete storage that is in use. In that case a destroy, or a change that replaces the storage, fails with the API's message, and Terraform keeps the storage in its state. On `draining` storage, a refused delete can still start a removal that cannot be undone: `status.draining.removal_started` is then true, and another destroy finishes the removal.
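
Because a delete can start an irreversible removal, it may be worth blocking accidental destroys at plan time and surfacing the removal flag. A minimal sketch; the names `guarded` and `removal_started` are hypothetical.

```terraform
resource "anthropic_beta_external_storage" "guarded" {
  provider_config = {
    aws = {
      account_id  = "111122223333"
      bucket_name = "acme-safety-retention"
      region      = "us-east-1"
    }
  }

  lifecycle {
    # Reject any plan that would destroy or replace this storage.
    prevent_destroy = true
  }
}

# try() falls back to false if the attribute can't be read.
output "removal_started" {
  value = try(anthropic_beta_external_storage.guarded.status.draining.removal_started, false)
}
```

`prevent_destroy` applies only while the resource block stays in the configuration; deleting the block removes the protection too.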

## Example Usage

```terraform
resource "anthropic_beta_external_storage" "example_beta_external_storage" {
  provider_config = {
    aws = {
      account_id  = "111122223333"
      bucket_name = "acme-safety-retention"
      region      = "us-east-1"
    }
  }
}
```

<!-- schema generated by tfplugindocs -->
## Schema

### Required

- `provider_config` (Attributes) Cannot be updated in place: changing it replaces (destroys and re-creates) the resource. (see [below for nested schema](#nestedatt--provider_config))

### Optional

- `betas` (List of String) Values to send in the `anthropic-beta` header, in addition to `efs-2026-10-01` (always sent) and the provider's `betas`. Changing only this list updates the resource in place. If the API stops accepting a value, correct the list and run `terraform apply -refresh=false`.
- `display_name` (String) Human-friendly display name.
- `user_profile_id` (String) The user profile to bind the storage to. The storage can be attached only to workspaces with this profile, and the bucket's setup must name the same ID. Cannot be updated in place: changing it replaces (destroys and re-creates) the resource.
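
The optional arguments can be combined roughly as in this sketch. The variables, the resource name and the display name are hypothetical, and no specific beta value or profile ID is assumed.

```terraform
# Hypothetical input: must match the ID named in the bucket's setup.
variable "user_profile_id" {
  type = string
}

# Hypothetical input: extra anthropic-beta values, empty by default.
variable "extra_betas" {
  type    = list(string)
  default = []
}

resource "anthropic_beta_external_storage" "with_options" {
  display_name    = "Safety retention"  # example label
  user_profile_id = var.user_profile_id # changing this replaces the resource
  betas           = var.extra_betas     # changing only this updates in place

  provider_config = {
    aws = {
      account_id  = "111122223333"
      bucket_name = "acme-safety-retention"
      region      = "us-east-1"
    }
  }
}
```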

### Read-Only

- `created_at` (String)
- `id` (String) The External Storage ID, which starts with `estrg_`. Through Claude Platform on AWS, storage whose `provider_config.type` is `aws` has its bucket ARN as its ID instead: `arn:<partition>:s3:::<bucket_name>`, where `<partition>` is the partition of the bucket's region.
- `setup_template_version` (String) The version of Anthropic's setup template whose IAM role names this storage was found to use at activation. Null if no version was recorded, as for storage not yet activated or not on S3.
- `status` (Attributes) (see [below for nested schema](#nestedatt--status))
- `updated_at` (String)

<a id="nestedatt--provider_config"></a>
### Nested Schema for `provider_config`

Optional:

- `aws` (Attributes) (see [below for nested schema](#nestedatt--provider_config--aws))
- `gcp` (Attributes) (see [below for nested schema](#nestedatt--provider_config--gcp))

<a id="nestedatt--provider_config--aws"></a>
### Nested Schema for `provider_config.aws`

Optional:

- `account_id` (String) 12-digit ID of the AWS account that owns the bucket.
- `bucket_name` (String) The bucket's name, without `s3://`: 3 to 63 lower-case letters, digits and hyphens, starting and ending with a letter or digit.
- `region` (String) The bucket's AWS region. Activating the storage fails if Anthropic can't use buckets in that region.
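
These format rules can be checked before any API call with input validation. A minimal sketch with hypothetical variable names; it covers only the rules listed here and doesn't check whether Anthropic can use the region.

```terraform
# Hypothetical input for provider_config.aws.account_id.
variable "aws_account_id" {
  type = string

  validation {
    condition     = can(regex("^[0-9]{12}$", var.aws_account_id))
    error_message = "The account ID must be exactly 12 digits."
  }
}

# Hypothetical input for provider_config.aws.bucket_name.
variable "s3_bucket_name" {
  type = string

  validation {
    # First and last characters plus 1 to 61 in between gives 3 to 63 in total.
    condition     = can(regex("^[a-z0-9][a-z0-9-]{1,61}[a-z0-9]$", var.s3_bucket_name))
    error_message = "Use 3 to 63 lower-case letters, digits and hyphens, starting and ending with a letter or digit."
  }
}
```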


<a id="nestedatt--provider_config--gcp"></a>
### Nested Schema for `provider_config.gcp`

Optional:

- `bucket_name` (String) The bucket's name, without `gs://`: 3 to 63 lower-case letters, digits and hyphens, starting and ending with a letter or digit. It can't start with `goog` or contain `google`.
- `project_number` (String) Project number, not project ID, of the Google Cloud project that holds the bucket.
- `region` (String) The bucket's Google Cloud region, such as `us-east5`: one of the single regions that the setup guide lists. Dual-regions and multi-regions aren't supported.
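
A sketch of these rules as input validation, with hypothetical variable names. It assumes that a digits-only check is enough to catch a project ID passed in place of the project number, and it leaves the region to the setup guide's list.

```terraform
# Hypothetical input for provider_config.gcp.bucket_name.
variable "gcs_bucket_name" {
  type = string

  validation {
    condition     = can(regex("^[a-z0-9][a-z0-9-]{1,61}[a-z0-9]$", var.gcs_bucket_name))
    error_message = "Use 3 to 63 lower-case letters, digits and hyphens, starting and ending with a letter or digit."
  }

  validation {
    # regex() succeeds when a forbidden pattern is present, so negate the result.
    condition     = !can(regex("^goog|google", var.gcs_bucket_name))
    error_message = "The name can't start with \"goog\" or contain \"google\"."
  }
}

# Hypothetical input for provider_config.gcp.project_number.
variable "gcp_project_number" {
  type = string

  validation {
    # Assumption: a digits-only check is enough to reject a project ID.
    condition     = can(regex("^[0-9]+$", var.gcp_project_number))
    error_message = "Pass the numeric project number, not the project ID."
  }
}
```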



<a id="nestedatt--status"></a>
### Nested Schema for `status`

Read-Only:

- `active` (Attributes) (see [below for nested schema](#nestedatt--status--active))
- `available` (Attributes) (see [below for nested schema](#nestedatt--status--available))
- `draining` (Attributes) (see [below for nested schema](#nestedatt--status--draining))
- `pending_configuration` (Attributes) (see [below for nested schema](#nestedatt--status--pending_configuration))
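
To read the state as a single string, one option is to pick the nested attribute that is set. This sketch assumes at most one of the four attributes is non-null at a time. It refers to the resource from Example Usage, and the output name is hypothetical.

```terraform
# Assumption: at most one status attribute is non-null.
# one() returns null for an empty list and fails if there is more than one match.
output "external_storage_state" {
  value = one([
    for name, detail in anthropic_beta_external_storage.example_beta_external_storage.status :
    name if detail != null
  ])
}
```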

<a id="nestedatt--status--active"></a>
### Nested Schema for `status.active`

Read-Only:

- `healthy` (Boolean) Whether the bucket passed its latest recorded check. It can stay `true` after the bucket stops working, so don't use it for monitoring.
- `last_checked_at` (String) When the bucket's latest recorded check ran, in RFC 3339 format.


<a id="nestedatt--status--available"></a>
### Nested Schema for `status.available`

Read-Only:

- `healthy` (Boolean) Whether the bucket passed its latest recorded check. It can stay `true` after the bucket stops working, so don't use it for monitoring.
- `last_checked_at` (String) When the bucket's latest recorded check ran, in RFC 3339 format.


<a id="nestedatt--status--draining"></a>
### Nested Schema for `status.draining`

Read-Only:

- `healthy` (Boolean) Whether the bucket passed its latest recorded check. It can stay `true` after the bucket stops working, so don't use it for monitoring.
- `last_checked_at` (String) When the bucket's latest recorded check ran, in RFC 3339 format.
- `removal_started` (Boolean) True once a delete has started removing this storage. The removal can't be undone, the storage can no longer be attached, and another delete finishes the removal.


<a id="nestedatt--status--pending_configuration"></a>
### Nested Schema for `status.pending_configuration`

## Import

Import existing storage by its ID with the [`terraform import` command](https://developer.hashicorp.com/terraform/cli/commands/import), for example:

```shell
terraform import anthropic_beta_external_storage.example_beta_external_storage '<external_storage_id>'
```
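
On Terraform 1.5 or later, an `import` block should be able to express the same import in configuration. A minimal sketch, assuming it accepts the same ID as the command; replace the placeholder with the real ID.

```terraform
# Assumption: the import block takes the same ID as `terraform import`.
import {
  to = anthropic_beta_external_storage.example_beta_external_storage
  id = "<external_storage_id>"
}
```

Review the plan before applying: if `provider_config` doesn't match the existing storage, Terraform may plan a replacement.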
