---
# generated by https://github.com/hashicorp/terraform-plugin-docs
page_title: "anthropic_beta_memory Resource - Anthropic"
subcategory: ""
description: |-
  A text document at a path inside a memory store.
  content is null when the response uses view=basic. content_size_bytes and content_sha256 are always set, so you can detect changes without fetching the content. To retrieve, update, or delete a memory, pass its ID, which stays the same when its path changes.
  See the memory guide https://platform.claude.com/docs/en/managed-agents/memory#view-and-edit-memories to learn more about working with memories.
---

# anthropic_beta_memory (Resource)

A text document at a path inside a memory store.

`content` is `null` when the response uses `view=basic`. `content_size_bytes` and `content_sha256` are always set, so you can detect changes without fetching the content. To retrieve, update, or delete a memory, pass its ID, which stays the same when its path changes.

See the [memory guide](https://platform.claude.com/docs/en/managed-agents/memory#view-and-edit-memories) to learn more about working with memories.

## Example Usage

```terraform
resource "anthropic_beta_memory" "example_beta_memory" {
  memory_store_id = anthropic_beta_memory_store.example_beta_memory_store.id
  content         = "Re-run a failed job once before you investigate; a second failure is not a flake."
  path            = "/runbooks/flaky-jobs.md"
}
```

<!-- schema generated by tfplugindocs -->
## Schema

### Required

- `content` (String) The UTF-8 text content of the new memory. Pass `""` to create an empty memory.

The maximum size is 100 kB (102,400 bytes).
- `memory_store_id` (String) The ID of the memory store to create the memory in (`memstore_...`).
Cannot be updated in place: changing it replaces (destroys and re-creates) the resource.
- `path` (String) The path of the new memory, such as `/projects/foo/notes.md`. Paths are case-sensitive.

A path starts with `/` and has 1 to 20 segments. A segment can't be empty and can't be `.` or `..`. A path can't contain control characters, format characters, or the line and paragraph separators U+2028 and U+2029. It must be in Unicode Normalization Form C and at most 1,024 bytes long.
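
Most of these `path` and `content` limits can be checked at plan time instead of waiting for the API to reject a request. The following is a minimal sketch using variable validation. The variable and resource names are hypothetical, "control characters" and "format characters" are assumed to mean the Unicode `Cc` and `Cf` categories, and the Normalization Form C rule is not checked.

```terraform
# Hypothetical input: the target store ID (memstore_...).
variable "memory_store_id" {
  type = string
}

# Hypothetical input: the memory path, checked against the documented rules.
variable "memory_path" {
  type    = string
  default = "/projects/foo/notes.md"

  validation {
    # A leading "/" followed by 1 to 20 non-empty segments.
    condition     = can(regex("^(/[^/]+){1,20}$", var.memory_path))
    error_message = "The path must start with \"/\" and have 1 to 20 non-empty segments."
  }

  validation {
    # No segment may be "." or "..".
    condition     = alltrue([for s in split("/", var.memory_path) : !contains([".", ".."], s)])
    error_message = "A path segment can't be \".\" or \"..\"."
  }

  validation {
    # Assumption: control and format characters map to Unicode Cc and Cf.
    condition     = !can(regex("[\\p{Cc}\\p{Cf}\\x{2028}\\x{2029}]", var.memory_path))
    error_message = "The path contains a disallowed character."
  }

  validation {
    # UTF-8 byte count, recovered from the unpadded Base64 length.
    condition     = floor(length(replace(base64encode(var.memory_path), "=", "")) * 3 / 4) <= 1024
    error_message = "The path must be at most 1,024 bytes long."
  }
}

# Hypothetical input: the default creates an empty memory.
variable "memory_content" {
  type    = string
  default = ""

  validation {
    # Same byte-count calculation, against the content limit.
    condition     = floor(length(replace(base64encode(var.memory_content), "=", "")) * 3 / 4) <= 102400
    error_message = "The content must be at most 102,400 bytes long."
  }
}

resource "anthropic_beta_memory" "validated" {
  memory_store_id = var.memory_store_id
  path            = var.memory_path
  content         = var.memory_content
}
```

The size checks go through `base64encode` because Terraform's `length` counts characters, while both limits are expressed in bytes.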

### Optional

- `betas` (List of String) Values to send in the `anthropic-beta` header, in addition to `agent-memory-2026-07-22` (always sent) and the provider's `betas`. Changing only this list updates the resource in place. If the API stops accepting a value, correct the list and run `terraform apply -refresh=false`.
- `precondition` (Attributes) The condition that the memory must meet for the update to apply. Omit it to update unconditionally (see [below for nested schema](#nestedatt--precondition)).

  If the memory doesn't meet the condition, the request fails with HTTP status 409.
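
One way to keep `betas` easy to correct is to drive it from a variable, as in this minimal sketch. The variable and resource names are hypothetical, and no beta values are shown because the accepted values depend on the API.

```terraform
# Hypothetical input: the target store ID (memstore_...).
variable "memory_store_id" {
  type = string
}

# Hypothetical input: extra anthropic-beta values. null leaves the argument unset.
variable "extra_betas" {
  type    = list(string)
  default = null
}

resource "anthropic_beta_memory" "with_betas" {
  memory_store_id = var.memory_store_id
  path            = "/projects/foo/notes.md"
  content         = ""

  # agent-memory-2026-07-22 is always sent, so it doesn't need to be listed here.
  betas = var.extra_betas
}
```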

### Read-Only

- `content_sha256` (String) Lowercase hex SHA-256 digest of the UTF-8 `content` bytes (64 characters). The server applies no normalization, so clients can compute the same hash locally for staleness checks and as the value for a `content_sha256` precondition on update. Always populated, regardless of `view`.
- `content_size_bytes` (Number) The size of the memory's `content` in UTF-8 bytes. It is set regardless of `view`.
- `created_at` (String) When this memory was created, in RFC 3339 format.
- `id` (String) The unique ID of the memory (`mem_...`). It stays the same when the memory's path changes.

  To retrieve, update, or delete the memory, pass this ID.
- `memory_version_id` (String) The ID of the memory version that holds the memory's current content (`memver_...`).

  Memory versions don't have a flag that marks the latest one. To identify it, compare version IDs with this field.

  See the [memory guide](https://platform.claude.com/docs/en/managed-agents/memory#audit-memory-changes) to learn more about memory versions.
- `updated_at` (String) When the memory was last changed, in RFC 3339 format.

  To find out who made the change, look at `created_by` on the memory version that `memory_version_id` references.
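
The read-only attributes above are enough for a simple staleness check. This sketch compares the stored hash with one computed by Terraform's `sha256` function, which hashes the UTF-8 bytes of a string and returns lowercase hex. The variable, local, resource, and output names are hypothetical, and it assumes a refresh updates `content_sha256` in state.

```terraform
# Hypothetical input: the target store ID (memstore_...).
variable "memory_store_id" {
  type = string
}

locals {
  # The content this configuration expects the memory to hold.
  expected_content = "Re-run a failed job once before you investigate; a second failure is not a flake."
}

resource "anthropic_beta_memory" "tracked" {
  memory_store_id = var.memory_store_id
  path            = "/runbooks/flaky-jobs.md"
  content         = local.expected_content
}

# false when the hash in state differs from the locally computed hash.
# Assumption: a refresh updates content_sha256 in state.
output "content_is_current" {
  value = anthropic_beta_memory.tracked.content_sha256 == sha256(local.expected_content)
}

# The version to look up when auditing who made the latest change.
output "current_version_id" {
  value = anthropic_beta_memory.tracked.memory_version_id
}
```

Running `terraform apply -refresh-only` should update both outputs without writing to the memory.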

<a id="nestedatt--precondition"></a>
### Nested Schema for `precondition`

Required:

- `content_sha256` (Attributes) (see [below for nested schema](#nestedatt--precondition--content_sha256))

<a id="nestedatt--precondition--content_sha256"></a>
### Nested Schema for `precondition.content_sha256`

Optional:

- `content_sha256` (String) Expected `content_sha256` of the stored memory (64 lowercase hexadecimal characters). Typically the `content_sha256` returned by a prior read or list call. Because the server applies no content normalization, clients can also compute this locally as the SHA-256 of the UTF-8 content bytes.
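
Because the name `content_sha256` appears at two levels, the nesting is easier to see in a complete block. This is a minimal sketch of a conditional update; the variable and resource names are hypothetical, and it assumes the expected hash is supplied only when updating a memory that already exists.

```terraform
# Hypothetical input: the target store ID (memstore_...).
variable "memory_store_id" {
  type = string
}

# Hypothetical input: the hash of the content currently stored, not the new content.
# Assumption: set only for updates. null omits the precondition.
variable "expected_sha256" {
  type    = string
  default = null
}

resource "anthropic_beta_memory" "guarded" {
  memory_store_id = var.memory_store_id
  path            = "/runbooks/flaky-jobs.md"
  content         = "Re-run a failed job once before you investigate; a second failure is not a flake."

  # The update fails with HTTP status 409 if the stored hash doesn't match.
  precondition = var.expected_sha256 == null ? null : {
    content_sha256 = {
      content_sha256 = var.expected_sha256
    }
  }
}
```

The hash comes in through a variable because a resource argument can't reference the same resource's own attributes.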

## Import

Import an existing memory with the [`terraform import` command](https://developer.hashicorp.com/terraform/cli/commands/import), passing the memory store ID and the memory ID separated by `/`. For example:

```shell
terraform import anthropic_beta_memory.example_beta_memory '<memory_store_id>/<memory_id>'
```
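
The same import can be sketched declaratively with an `import` block, assuming the provider accepts the same `<memory_store_id>/<memory_id>` format there and Terraform is version 1.6 or later (needed for variables in `id`). The variable names are hypothetical.

```terraform
# Hypothetical inputs: the existing store (memstore_...) and memory (mem_...) IDs.
variable "memory_store_id" {
  type = string
}

variable "memory_id" {
  type = string
}

import {
  to = anthropic_beta_memory.example_beta_memory
  # Assumption: same composite ID format as the CLI command.
  id = "${var.memory_store_id}/${var.memory_id}"
}

# Match path and content to the stored memory, or the plan will also propose an update.
resource "anthropic_beta_memory" "example_beta_memory" {
  memory_store_id = var.memory_store_id
  content         = "Re-run a failed job once before you investigate; a second failure is not a flake."
  path            = "/runbooks/flaky-jobs.md"
}
```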
