---
# generated by https://github.com/hashicorp/terraform-plugin-docs
page_title: "anthropic_beta_memory_store Resource - Anthropic"
subcategory: ""
description: |-
  A memory_store is a named container for agent memories, scoped to a workspace. Attach a store to a session via resources[] to mount it as a directory the agent can read and write.
---

# anthropic_beta_memory_store (Resource)

A `memory_store` is a named container for agent memories, scoped to a workspace. Attach a store to a session via `resources[]` to mount it as a directory the agent can read and write.

## Example Usage

```terraform
resource "anthropic_beta_memory_store" "example_beta_memory_store" {
  name        = "team-runbooks"
  description = "Runbooks the agent reads before acting and extends with what it learns."
}
```

<!-- schema generated by tfplugindocs -->
## Schema

### Required

- `name` (String) The name of the memory store, 1 to 255 characters long, without control characters. Names don't have to be unique in a workspace.

  In a session, the store's directory under `/mnt/memory/` is based on this name. The name is lowercased and every run of characters other than ASCII letters and digits becomes one hyphen. The session's memory store resource gives the exact path in `mount_path`.

  See the [memory guide](https://platform.claude.com/docs/en/managed-agents/memory#how-the-agent-accesses-memory) to learn more about how agents access memory stores.
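
The naming rule for the directory can be approximated in configuration. This is a minimal sketch; `store_name`, `approx_mount_dir`, and the sample name are hypothetical.

```terraform
locals {
  # Hypothetical store name.
  store_name = "Team Runbooks / EU"

  # Lowercase the name, then collapse each run of characters other than
  # ASCII letters and digits into one hyphen. The slashes around the
  # pattern make replace() treat it as a regular expression.
  store_slug = replace(lower(local.store_name), "/[^a-z0-9]+/", "-")
}

output "approx_mount_dir" {
  value = "/mnt/memory/${local.store_slug}" # "/mnt/memory/team-runbooks-eu"
}
```

Different names can produce the same slug (for example, `Team Runbooks` and `team_runbooks`), so treat this value as a preview and rely on `mount_path` for the real location.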

### Optional

- `betas` (List of String) Values to send in the `anthropic-beta` header, in addition to `agent-memory-2026-07-22` (always sent) and the provider's `betas`. Changing only this list updates the resource in place. If the API stops accepting a value, correct the list and run `terraform apply -refresh=false`.
- `deletion_protection` (Boolean) Whether Terraform refuses to destroy or replace the memory store (either operation deletes it). Defaults to `true`. To destroy or replace the store, set this to `false` and apply that change first.
- `description` (String) Free-text description of what the store contains, up to 1,024 characters. Included in the agent's system prompt when the store is attached, so word it to be useful to the agent.
- `metadata` (Map of String) Key-value pairs for your own use, such as the end user that the store belongs to. The agent doesn't see them.

  A store has at most 16 pairs. Keys are 1 to 64 characters long and values at most 512 characters.
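
The following sketch combines `metadata` and `deletion_protection`, and checks the `metadata` limits at plan time. The variable names, the resource label, and the sample values are hypothetical.

```terraform
# Hypothetical variable: metadata for your own use, not visible to the agent.
variable "store_metadata" {
  type    = map(string)
  default = { end_user = "user-1234" }

  validation {
    condition     = length(var.store_metadata) <= 16
    error_message = "A memory store has at most 16 metadata pairs."
  }

  validation {
    condition = alltrue([
      for k, v in var.store_metadata :
      length(k) >= 1 && length(k) <= 64 && length(v) <= 512
    ])
    error_message = "Keys must be 1 to 64 characters and values at most 512 characters."
  }
}

# Hypothetical variable: mirrors the provider's default of true.
variable "protect_store" {
  type    = bool
  default = true
}

resource "anthropic_beta_memory_store" "user_preferences" {
  name                = "user-preferences"
  description         = "Preferences this user has stated. Check before answering."
  metadata            = var.store_metadata
  deletion_protection = var.protect_store
}
```

With this layout, removing the store takes two runs: `terraform apply -var='protect_store=false'` to lift the protection, then `terraform destroy -var='protect_store=false'`. Note that `terraform destroy` removes every resource in the configuration, not only the store.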

### Read-Only

- `archived_at` (String) When the memory store was archived, in RFC 3339 format, or `null` if it hasn't been.

  Archiving can't be undone. You can't attach an archived store to new sessions, update the store, or create or update its memories. You can still read and delete its memories, redact their versions, and delete the store.

  See the [memory guide](https://platform.claude.com/docs/en/managed-agents/memory#archive-a-store) to learn more about archiving.
- `created_at` (String) When the memory store was created, in RFC 3339 format.
- `id` (String) The unique ID of the memory store (`memstore_...`). Use it to attach the store to a session.
- `updated_at` (String) When the memory store was last changed, in RFC 3339 format.

  Changing the store's `name`, `description`, or `metadata` updates this timestamp, and so does archiving the store. Changes to the store's memories don't.
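
Read-only attributes can be exposed as outputs. This is a minimal sketch that assumes the `example_beta_memory_store` resource from Example Usage is in the same module; the output names are hypothetical.

```terraform
# Hypothetical output: the ID to use when attaching the store to a session.
output "memory_store_id" {
  value = anthropic_beta_memory_store.example_beta_memory_store.id
}

# Hypothetical output: archived_at is null until the store is archived,
# so this is true only for an archived store.
output "memory_store_is_archived" {
  value = anthropic_beta_memory_store.example_beta_memory_store.archived_at != null
}
```

These values come from Terraform state, so a store archived outside Terraform shows up only after the next refresh.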

## Import

Import an existing memory store by its ID with the [`terraform import` command](https://developer.hashicorp.com/terraform/cli/commands/import), for example:

```shell
terraform import anthropic_beta_memory_store.example_beta_memory_store '<memory_store_id>'
```
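
In Terraform 1.5 and later, the same import can be declared with an `import` block. This is a sketch, assuming the block accepts the same ID as the command and that the `example_beta_memory_store` resource from Example Usage is in the configuration.

```terraform
import {
  # The resource address that will manage the existing store.
  to = anthropic_beta_memory_store.example_beta_memory_store

  # Assumption: same ID as the CLI command. Replace the placeholder.
  id = "<memory_store_id>"
}
```

Run `terraform plan` to preview the import and `terraform apply` to perform it.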
