---
# generated by https://github.com/hashicorp/terraform-plugin-docs
page_title: "anthropic_beta_organization_webhook Resource - Anthropic"
subcategory: ""
description: |-
  A webhook endpoint that belongs to the organization rather than to one of its workspaces: an HTTPS URL that receives a signed request for each event it subscribes to.
  This resource requires an organization-level credential. The API returns a 404 if Anthropic has not enabled the feature for your organization, or if the org:admin token is tied to a workspace other than the default one.
  The signing secret is not an attribute, so Terraform does not store it. After the endpoint is created, regenerate the secret with the API (POST /v1/organizations/webhooks/{webhook_endpoint_id}/regenerate_signing_secret, using the resource's id as webhook_endpoint_id) and store the value it returns. Deliveries can start as soon as the endpoint is created, but the receiver cannot verify them until the secret is regenerated and stored. Replacing the resource creates a new endpoint with a new secret, so regenerate the secret after every replacement.
---

# anthropic_beta_organization_webhook (Resource)

A webhook endpoint that belongs to the organization rather than to one of its workspaces: an HTTPS URL that receives a signed request for each event it subscribes to.

This resource requires an organization-level credential. The API returns a 404 if Anthropic has not enabled the feature for your organization, or if the `org:admin` token is tied to a workspace other than the default one.

The signing secret is not an attribute, so Terraform does not store it. After the endpoint is created, regenerate the secret with the API (`POST /v1/organizations/webhooks/{webhook_endpoint_id}/regenerate_signing_secret`, using the resource's `id` as `webhook_endpoint_id`) and store the value it returns. Deliveries can start as soon as the endpoint is created, but the receiver cannot verify them until the secret is regenerated and stored. Replacing the resource creates a new endpoint with a new secret, so regenerate the secret after every replacement.
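
One way to keep that manual step visible is to expose the request path as an output. A minimal sketch, where the resource label `secret_demo`, the URL, and the output name are hypothetical:

```terraform
# Hypothetical resource label and URL.
resource "anthropic_beta_organization_webhook" "secret_demo" {
  enabled_events = ["user_profile.enforcement_action_opened"]
  url            = "https://example.com/anthropic-webhooks"
}

# Hypothetical output name. It holds only the path to POST to, never the secret.
output "regenerate_signing_secret_path" {
  description = "POST to this path after the endpoint is created or replaced."
  value       = "/v1/organizations/webhooks/${anthropic_beta_organization_webhook.secret_demo.id}/regenerate_signing_secret"
}
```

Because the output depends on `id`, a plan that replaces the endpoint also shows this output changing, which is a cue to regenerate the secret.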

## Example Usage

```terraform
resource "anthropic_beta_organization_webhook" "example_beta_organization_webhook" {
  enabled_events = [
    "user_profile.enforcement_action_opened",
    "user_profile.enforcement_action_resolved",
  ]
  url  = "https://example.com/anthropic-webhooks"
  name = "Enforcement actions"
}
```

<!-- schema generated by tfplugindocs -->
## Schema

### Required

- `enabled_events` (Set of String) The event types to deliver to the endpoint. Must list at least one.
- `url` (String, Sensitive) The HTTPS URL that deliveries are sent to.
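
Since `url` is sensitive, it can be passed in through a sensitive variable rather than written into the configuration. A minimal sketch, where the variable name `webhook_url`, its validation rule, and the resource label `from_variable` are hypothetical:

```terraform
# Hypothetical variable; supply it with TF_VAR_webhook_url or a .tfvars file.
variable "webhook_url" {
  type      = string
  sensitive = true

  validation {
    # Reject non-HTTPS values before any request reaches the API.
    condition     = can(regex("^https://", var.webhook_url))
    error_message = "The webhook URL must start with https://."
  }
}

# Hypothetical resource label; only the two required arguments are set.
resource "anthropic_beta_organization_webhook" "from_variable" {
  enabled_events = ["user_profile.enforcement_action_resolved"]
  url            = var.webhook_url
}
```

Marking a value sensitive hides it from plan and apply output, but Terraform still writes it to state.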

### Optional

- `betas` (List of String) Values to send in the `anthropic-beta` header, in addition to `webhooks-2026-10-07` (always sent) and the provider's `betas`. Changing only this list updates the resource in place. If the API stops accepting a value, correct the list and run `terraform apply -refresh=false`.
- `description` (String) Notes about the endpoint. Removing `description` from the configuration keeps the current value; to clear it, set it to `""`.
- `name` (String) A short label for the endpoint. Removing `name` from the configuration keeps the current value; to clear it, set it to `""`.
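
The difference between omitting an optional argument and clearing it is easiest to see side by side. A minimal sketch for an endpoint that already has a name and a description, where the resource label `optional_demo`, the URL, and the variable `extra_betas` are hypothetical:

```terraform
# Hypothetical variable. A null value is the same as omitting `betas`.
variable "extra_betas" {
  type    = list(string)
  default = null
}

# Hypothetical resource label and URL.
resource "anthropic_beta_organization_webhook" "optional_demo" {
  enabled_events = ["user_profile.enforcement_action_opened"]
  url            = "https://example.com/anthropic-webhooks"

  # `name` is omitted, so the endpoint keeps its current name.

  # An empty string clears the current description.
  description = ""

  # Sent in addition to webhooks-2026-10-07 and the provider's `betas`.
  betas = var.extra_betas
}
```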

### Read-Only

- `created_at` (String) When the endpoint was created, in RFC 3339 format.
- `disabled_reason` (String) Why Anthropic disabled the endpoint automatically. The value is an empty string when the endpoint is enabled or when you disabled it yourself.
- `id` (String) ID of the webhook endpoint.
- `state` (String) Whether deliveries are sent to the endpoint. Terraform does not change `state`. To disable an endpoint, or to enable it again after the API disables it (`disabled_reason` says why), use the API. Available values: "disabled", "enabled".
- `updated_at` (String) When the endpoint was last changed, in RFC 3339 format.
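
Terraform cannot re-enable a disabled endpoint, but it can report one by reading `state` and `disabled_reason`. A minimal sketch, assuming Terraform 1.5 or later for `check` blocks, where the labels `monitored` and `webhook_enabled` and the URL are hypothetical:

```terraform
# Hypothetical resource label and URL.
resource "anthropic_beta_organization_webhook" "monitored" {
  enabled_events = ["user_profile.enforcement_action_opened"]
  url            = "https://example.com/anthropic-webhooks"
}

# Hypothetical check name; assumes Terraform 1.5 or later.
check "webhook_enabled" {
  assert {
    condition = anthropic_beta_organization_webhook.monitored.state == "enabled"
    # The reason is empty when the endpoint was disabled manually.
    error_message = "The webhook endpoint is disabled. Reason: \"${anthropic_beta_organization_webhook.monitored.disabled_reason}\"."
  }
}
```

A failed `check` produces a warning instead of an error, so a disabled endpoint does not block unrelated changes.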

## Import

Import an existing endpoint by its ID with the [`terraform import` command](https://developer.hashicorp.com/terraform/cli/commands/import), for example:

```shell
terraform import anthropic_beta_organization_webhook.example_beta_organization_webhook '<webhook_endpoint_id>'
```
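
The same import can also be declared in configuration, so it can be reviewed in a plan first. A minimal sketch, assuming Terraform 1.5 or later for `import` blocks, where the resource label `imported`, the event list, and the URL are hypothetical and should match the existing endpoint:

```terraform
# Assumes Terraform 1.5 or later. Replace the placeholder with the endpoint's ID.
import {
  to = anthropic_beta_organization_webhook.imported
  id = "<webhook_endpoint_id>"
}

# Hypothetical label and values; any that differ from the existing endpoint
# show up as changes in the plan.
resource "anthropic_beta_organization_webhook" "imported" {
  enabled_events = ["user_profile.enforcement_action_opened"]
  url            = "https://example.com/anthropic-webhooks"
}
```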
