---
# generated by https://github.com/hashicorp/terraform-plugin-docs
page_title: "anthropic_beta_rbac_group Resource - Anthropic"
subcategory: ""
description: |-
  Manages an RBAC (role-based access control) Group.
---

# anthropic_beta_rbac_group (Resource)

Manages an RBAC (role-based access control) Group.

## Example Usage

```terraform
resource "anthropic_beta_rbac_group" "example_beta_rbac_group" {
  name = "Engineering"
}
```

<!-- schema generated by tfplugindocs -->
## Schema

### Required

- `name` (String) Name of the RBAC Group. Uniqueness is not enforced, so more than one group can have the same name.
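
Because `name` is not unique, `id` is the safer way to tell groups apart. The following minimal sketch declares two groups that share a name. The `for_each` keys, the resource label `shared_name`, and the output name are hypothetical.

```terraform
# Hypothetical keys: they exist only in Terraform and are not sent as arguments.
resource "anthropic_beta_rbac_group" "shared_name" {
  for_each = toset(["first", "second"])

  # Both instances use the same name, which the schema allows.
  name = "Engineering"
}

# Hypothetical output: maps each for_each key to the ID of its group.
output "shared_name_group_ids" {
  value = { for key, group in anthropic_beta_rbac_group.shared_name : key => group.id }
}
```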

### Optional

- `deletion_protection` (Boolean) Whether Terraform refuses to destroy or replace the RBAC Group (both operations delete the group). Defaults to `true`. To destroy or replace the group, first set this to `false` and apply that change.
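
Removing a protected group therefore takes two separate runs. The following minimal sketch shows the configuration for the first run, assuming the group is the one declared in the example usage and is already in the Terraform state.

```terraform
# Assumption: this group already exists and is tracked in the state.
resource "anthropic_beta_rbac_group" "example_beta_rbac_group" {
  name = "Engineering"

  # Apply this change on its own before destroying or replacing the group.
  deletion_protection = false
}
```

Run `terraform apply` to record the new value. After that, run `terraform destroy` or remove the resource block and apply again.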

### Read-Only

- `created_at` (String) RFC 3339 timestamp of when the RBAC Group was created.
- `id` (String) ID of the RBAC Group.
- `role_ids` (List of String) IDs of the RBAC Roles attached to this RBAC Group. Role attachment is managed in the admin settings and is read-only through this API. A `null` value means role data was temporarily unavailable, not that the group has no roles; retry to get the actual list, which may be empty.
- `source_type` (String) How the RBAC Group was created: `"direct"` for groups created directly (for example, in the organization's admin settings), or `"scim"` for groups provisioned by the identity provider.
  Available values: `"direct"`, `"scim"`.
- `updated_at` (String) RFC 3339 timestamp of when the RBAC Group was last updated.
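
The read-only attributes can be referenced like any other resource attribute, but `role_ids` needs a `null` check before it is treated as a list. The following sketch shows one way to keep `null` and an empty list distinct. The local value, the output names, and the status strings are hypothetical.

```terraform
resource "anthropic_beta_rbac_group" "example_beta_rbac_group" {
  name = "Engineering"
}

locals {
  # Hypothetical local value, used only to shorten the expression below.
  role_ids = anthropic_beta_rbac_group.example_beta_rbac_group.role_ids
}

# Hypothetical output: check for null first, because length() rejects null.
output "role_status" {
  value = (
    local.role_ids == null
    ? "unavailable"
    : (length(local.role_ids) == 0 ? "none" : "attached")
  )
}

# Hypothetical output: true when the identity provider provisioned the group.
output "is_scim_provisioned" {
  value = anthropic_beta_rbac_group.example_beta_rbac_group.source_type == "scim"
}
```

If the status is `"unavailable"`, `terraform apply -refresh-only` is one way to retry, assuming the provider reads `role_ids` again on refresh.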

## Import

Import is supported using the [`terraform import` command](https://developer.hashicorp.com/terraform/cli/commands/import) and the ID of the RBAC Group, for example:

```shell
terraform import anthropic_beta_rbac_group.example_beta_rbac_group '<rbac_group_id>'
```
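
In Terraform v1.5.0 and later, the same import can be written as an `import` block, which lets you preview it with `terraform plan`. The following is a minimal sketch, assuming the block accepts the same ID format as the command and that the existing group is named `Engineering`.

```terraform
import {
  to = anthropic_beta_rbac_group.example_beta_rbac_group

  # Placeholder: replace with the ID of the existing group.
  # Assumption: same ID format as the terraform import command.
  id = "<rbac_group_id>"
}

resource "anthropic_beta_rbac_group" "example_beta_rbac_group" {
  # Assumption: matches the existing name, so the plan shows no name change.
  name = "Engineering"
}
```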
