---
# generated by https://github.com/hashicorp/terraform-plugin-docs
page_title: "anthropic_beta_rbac_group_member Resource - Anthropic"
subcategory: ""
description: |-
  Manages the membership of a User in an RBAC Group.
---

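# anthropic_beta_rbac_group_member (Resource)

Manages the membership of a User in an RBAC Group. Each resource instance links one User to one RBAC Group.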

## Example Usage

```terraform
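resource "anthropic_beta_rbac_group_member" "example_beta_rbac_group_member" {
  # Assumes this anthropic_beta_rbac_group resource is defined elsewhere in the configuration.
  # The user_id below is a placeholder; replace it with the ID of an existing User.
  rbac_group_id = anthropic_beta_rbac_group.example_beta_rbac_group.id
  user_id       = "user_01WxYzAbCdEfGhJkMnPqRsTu"
}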
```
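
Because the resource takes a single `user_id`, adding several Users to one group needs one instance per User. The following is a minimal sketch using Terraform's `for_each` meta-argument, assuming the group and Users already exist. The variable names `rbac_group_id` and `member_user_ids` and the resource label `members` are hypothetical.

```terraform
# Hypothetical input: ID of an existing RBAC Group.
variable "rbac_group_id" {
  type = string
}

# Hypothetical input: IDs of the existing Users to add to the group.
variable "member_user_ids" {
  type = set(string)
}

# Hypothetical label "members": one instance per User, keyed by User ID.
resource "anthropic_beta_rbac_group_member" "members" {
  for_each = var.member_user_ids

  rbac_group_id = var.rbac_group_id
  user_id       = each.value
}
```

Keying instances by User ID means that removing one ID from the set destroys only that membership. With `count` over a list, removing an entry shifts the indexes of the entries after it, which changes their `user_id` and forces them to be replaced.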

<!-- schema generated by tfplugindocs -->
## Schema

### Required

- `rbac_group_id` (String) ID of the RBAC Group. Cannot be updated in place: changing it replaces (destroys and re-creates) the resource.
- `user_id` (String) ID of the User. Cannot be updated in place: changing it replaces (destroys and re-creates) the resource.
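
Since a change to either argument destroys the existing membership, one way to guard against an accidental edit is Terraform's `prevent_destroy` lifecycle argument. This is a minimal sketch: the resource label `protected` is hypothetical, the `user_id` is a placeholder, and the referenced group is assumed to be defined elsewhere in the configuration.

```terraform
# Hypothetical label "protected".
resource "anthropic_beta_rbac_group_member" "protected" {
  # Assumes this group resource is defined elsewhere in the configuration.
  rbac_group_id = anthropic_beta_rbac_group.example_beta_rbac_group.id
  user_id       = "user_01WxYzAbCdEfGhJkMnPqRsTu" # placeholder ID

  lifecycle {
    # Makes Terraform reject any plan that would destroy or replace this membership.
    prevent_destroy = true
  }
}
```

The guard applies only while the resource block stays in the configuration; deleting the block removes the guard along with it.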

### Read-Only

- `created_at` (String) RFC 3339 timestamp of when the User was added to the RBAC Group.
- `email` (String) Email of the User.
- `id` (String) ID of the User.
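
Read-only attributes cannot be set in configuration, but other blocks can reference them. As a minimal sketch, assuming the `example_beta_rbac_group_member` resource from Example Usage is in the same module, two of them can be exposed as outputs. The output names are hypothetical.

```terraform
# Hypothetical output: when the User was added to the RBAC Group (RFC 3339 string).
output "member_added_at" {
  value = anthropic_beta_rbac_group_member.example_beta_rbac_group_member.created_at
}

# Hypothetical output: the User's email, redacted from plan and apply output.
output "member_email" {
  value     = anthropic_beta_rbac_group_member.example_beta_rbac_group_member.email
  sensitive = true
}
```

Marking the email output as `sensitive` is optional. It hides the value in plan and apply output but does not remove it from the state file.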

## Import

Import an existing membership with the [`terraform import` command](https://developer.hashicorp.com/terraform/cli/commands/import). The import ID is the RBAC Group ID and the User ID joined by a slash, for example:

```shell
terraform import anthropic_beta_rbac_group_member.example_beta_rbac_group_member '<rbac_group_id>/<user_id>'
```
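
Terraform 1.5 and later can also declare the import in configuration with an `import` block. This is a minimal sketch, assuming the provider accepts the same `<rbac_group_id>/<user_id>` ID format there and that the `example_beta_rbac_group_member` resource from Example Usage is defined in the root module.

```terraform
import {
  # Address of the resource block that will manage the existing membership.
  to = anthropic_beta_rbac_group_member.example_beta_rbac_group_member

  # Assumed to match the CLI import ID format; replace both placeholders with real IDs.
  id = "<rbac_group_id>/<user_id>"
}
```

Review `terraform plan` before applying: if the configured `rbac_group_id` or `user_id` differs from the imported membership, the plan would replace it rather than only import it.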
