---
# generated by https://github.com/hashicorp/terraform-plugin-docs
page_title: "anthropic_beta_skill Resource - Anthropic"
subcategory: ""
description: |-
  A Claude skill: a directory of files with a SKILL.md at its root. This is the beta version of anthropic_skill. Changing a file publishes a new version. Changing the name in SKILL.md, and renaming its directory to match, replaces the skill. Destroying or replacing the skill deletes every published version. If someone publishes a version outside Terraform, the next apply publishes your files again.
---

# anthropic_beta_skill (Resource)

A Claude skill: a directory of files with a `SKILL.md` at its root. This is the beta version of `anthropic_skill`.

Changing a file publishes a new version. Changing the `name` in `SKILL.md`, and renaming its directory to match, replaces the skill. Destroying or replacing the skill deletes every published version. If someone publishes a version outside Terraform, the next apply publishes your files again.

## Example Usage

```terraform
resource "anthropic_beta_skill" "example_beta_skill" {
  display_name = "House SQL style"

  # Put all files in one top-level directory, with SKILL.md at its root.
  file {
    path    = "sql-style/SKILL.md"
    content = <<-EOT
      ---
      name: sql-style
      description: Write SQL that follows the team's house style.
      ---

      Lowercase keywords, one clause per line, CTEs over nested subqueries.
    EOT
  }

  file {
    path    = "sql-style/conventions.md"
    content = "- lowercase keywords\n- one clause per line\n- prefer CTEs\n"
  }
}

# Publishes every file under runbooks/. The directory's name must match the
# `name` in runbooks/SKILL.md.
resource "anthropic_beta_skill" "from_directory" {
  dynamic "file" {
    for_each = fileset(path.module, "runbooks/**")
    content {
      path   = file.value
      source = "${path.module}/${file.value}"
    }
  }
}
```
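The directory name and the `name` in `SKILL.md` must match, so it can help to derive both from one value. The following is a minimal sketch of that pattern; the local `skill_name`, the resource label `named_once`, and the skill text are hypothetical.

```terraform
locals {
  # Hypothetical local: the single place where the skill's name is set.
  skill_name = "sql-style"
}

# Hypothetical resource label.
resource "anthropic_beta_skill" "named_once" {
  file {
    # The top-level directory comes from the local...
    path = "${local.skill_name}/SKILL.md"

    # ...and so does the `name` field, so the two always match.
    content = <<-EOT
      ---
      name: ${local.skill_name}
      description: Write SQL that follows the team's house style.
      ---

      Lowercase keywords, one clause per line, CTEs over nested subqueries.
    EOT
  }
}
```

Editing `skill_name` changes the name and the directory together, which replaces the skill. Editing only the text below the front matter publishes a new version.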

<!-- schema generated by tfplugindocs -->
## Schema

### Optional

- `betas` (List of String) Values to send in the `anthropic-beta` header, in addition to the provider's `betas`. Changing only this list updates the resource in place. If the API stops accepting a value, correct the list and run `terraform apply -refresh=false`. The flag skips the refresh step, which works from state and so still has the old list.
- `deletion_protection` (Boolean) Whether Terraform refuses to destroy or replace the skill; either action deletes it. Defaults to `true`. To destroy or replace the skill, set this to `false` and apply that change first.
- `display_name` (String) Single-line label for the skill, at most 255 characters. Defaults to the `name` in `SKILL.md`. Changing it replaces the skill, which deletes every published version.
- `file` (Block Set) A file in the skill. Put all files in one top-level directory, with `SKILL.md` at its root. Declare every file, because a new version contains only the files declared here. (see [below for nested schema](#nestedblock--file))
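One possible way to handle the two-step `deletion_protection` workflow is to drive the argument from a variable. This is a sketch, not a required layout; the variable `allow_skill_deletion`, the resource label `protected`, and the local `sql-style/SKILL.md` file are assumptions.

```terraform
# Hypothetical variable: false keeps deletion protection on.
variable "allow_skill_deletion" {
  type    = bool
  default = false
}

# Hypothetical resource label.
resource "anthropic_beta_skill" "protected" {
  # true by default here, matching the argument's own default.
  deletion_protection = !var.allow_skill_deletion

  file {
    path = "sql-style/SKILL.md"
    # Assumes this file exists on disk next to the configuration.
    source = "${path.module}/sql-style/SKILL.md"
  }
}
```

Run `terraform apply -var='allow_skill_deletion=true'` first so that protection is turned off. Then make the change that destroys or replaces the skill, passing the same `-var` again.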

### Read-Only

- `created_at` (String) When the skill was created.
- `id` (String) Unique identifier for the skill.
- `latest_version_id` (String) ID of the skill's newest version.
- `source` (String) Where the skill comes from: `custom` for a skill that Terraform manages.
- `source_sha256` (Map of String) The SHA-256 of each file whose content comes from `source`, as lowercase hex, keyed by the file's `path`.
- `type` (String) Object type.
- `updated_at` (String) When the skill's latest version was last updated.
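These attributes can be read like any other resource attribute. As a minimal sketch, the outputs here refer to the `from_directory` resource in Example Usage; the output names are hypothetical.

```terraform
# Hypothetical output: the skill's unique identifier.
output "runbooks_skill_id" {
  value = anthropic_beta_skill.from_directory.id
}

# Hypothetical output: the ID of the skill's newest version.
output "runbooks_latest_version_id" {
  value = anthropic_beta_skill.from_directory.latest_version_id
}

# Hypothetical output: the map is keyed by the file's `path` in the skill,
# not by its location on disk.
output "runbooks_skill_md_sha256" {
  value = anthropic_beta_skill.from_directory.source_sha256["runbooks/SKILL.md"]
}
```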

<a id="nestedblock--file"></a>
### Nested Schema for `file`

Required:

- `path` (String) Path of the file in the skill, such as `"my-skill/SKILL.md"`.

Optional:

- `content` (String) The file's content as UTF-8 text. Set exactly one of `content` and `source`.
- `source` (String) Path of a file on disk to upload, such as `"${path.module}/files/template.xlsx"`. Use it for binary or large files. State stores only the file's SHA-256. Set exactly one of `content` and `source`.
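A single skill can mix the two forms, as long as each `file` block sets only one of them. In this sketch, the skill name `report-builder`, the resource label `mixed_files`, and the skill text are hypothetical, and `files/template.xlsx` is assumed to exist in the module.

```terraform
# Hypothetical resource label and skill name.
resource "anthropic_beta_skill" "mixed_files" {
  # Short text file: inline `content`.
  file {
    path    = "report-builder/SKILL.md"
    content = <<-EOT
      ---
      name: report-builder
      description: Fill in the team's spreadsheet template.
      ---

      Start every report from template.xlsx.
    EOT
  }

  # Binary file: `source`, so state stores only its SHA-256.
  # Assumes files/template.xlsx exists in this module.
  file {
    path   = "report-builder/template.xlsx"
    source = "${path.module}/files/template.xlsx"
  }
}
```

The on-disk location in `source` does not have to mirror `path`. Only the second file appears in `source_sha256`, under the key `report-builder/template.xlsx`.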

## Import

Import an existing skill by its ID with the [`terraform import` command](https://developer.hashicorp.com/terraform/cli/commands/import), for example:

```shell
terraform import anthropic_beta_skill.example_beta_skill '<skill_id>'
```
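On Terraform 1.5 or later, an `import` block should express the same import in configuration. This sketch assumes the block accepts the same ID as the command and that `example_beta_skill` is declared as in Example Usage.

```terraform
# Requires Terraform 1.5 or later.
import {
  # The resource address that receives the imported skill.
  to = anthropic_beta_skill.example_beta_skill

  # Placeholder: replace with the skill's ID.
  # Assumed to use the same ID format as `terraform import`.
  id = "<skill_id>"
}
```

With a block, `terraform plan` previews the import before anything is written to state.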
