---
# generated by https://github.com/hashicorp/terraform-plugin-docs
page_title: "anthropic_beta_spend_limit Resource - Anthropic"
subcategory: ""
description: |-
  A configured spend limit: a cap on metered spend for one scope and period.
---

# anthropic_beta_spend_limit (Resource)

A configured spend limit: a cap on metered spend for one scope and period.

## Example Usage

```terraform
resource "anthropic_beta_spend_limit" "example_beta_spend_limit" {
  amount = "50000"
  scope  = { user = { user_id = "user_01WxYzAbCdEfGhJkMnPqRsTu" } }
  period = "monthly"
}
```

<!-- schema generated by tfplugindocs -->
## Schema

### Required

- `amount` (String) Limit amount as a non-negative integer decimal string in the minor unit of the organization's billing currency (cents for USD): "50000" is $500.00.
- `scope` (Attributes) What the limit applies to. Claude Enterprise organizations set `user` limits; Claude Console organizations set `organization` and `workspace` limits. Any other combination returns HTTP 400. Setting `organization` and `workspace` limits through the API is in an early access preview. To request access, contact your Anthropic account team.

  An organization has one limit per scope and period. If a limit already exists for this `scope` and `period`, applying the resource takes over that limit and sets its `amount`; destroying the resource deletes it.

  When `scope` or `period` changes, Terraform deletes the old limit before it creates the new one. If the create fails, neither limit is in place until the next successful apply.

  Cannot be updated in place: changing it replaces (destroys and re-creates) the resource. (see [below for nested schema](#nestedatt--scope))
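
Because `amount` is a string in minor units, it can be convenient to derive it from a whole-currency value. The following is a minimal sketch, assuming a USD billing currency (100 cents per dollar); the variable name `limit_usd` and the resource name `from_dollars` are hypothetical.

```terraform
# Hypothetical input: the cap in whole US dollars.
variable "limit_usd" {
  type    = number
  default = 500

  validation {
    # Whole, non-negative values keep the converted amount an integer.
    condition     = var.limit_usd >= 0 && floor(var.limit_usd) == var.limit_usd
    error_message = "The limit must be a non-negative whole number of dollars."
  }
}

resource "anthropic_beta_spend_limit" "from_dollars" {
  # Assumes USD: 500 dollars becomes the string "50000".
  amount = tostring(var.limit_usd * 100)
  scope  = { user = { user_id = "user_01WxYzAbCdEfGhJkMnPqRsTu" } }
  period = "monthly"
}
```

A currency with a different minor unit needs a different multiplier.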

### Optional

- `betas` (List of String) Values to send in the `anthropic-beta` header, in addition to the provider's `betas`. Changing only this list updates the resource in place. If the API stops accepting a value, correct the list and run `terraform apply -refresh=false`.
- `period` (String) How often the limit resets. `amount` caps spend within each period.

  Not every organization can use every period. When `period` changes, Terraform deletes the old limit before it creates the new one, so if the API refuses the new value, no limit is in place until the next successful apply.

  Available values: "daily", "monthly", "weekly".

  Cannot be updated in place: configuring a different value replaces (destroys and re-creates) the resource.
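
A rejected `period` can leave the scope without a limit, so one option is to validate the value up front and block accidental replacement with Terraform's `prevent_destroy` setting. This is a sketch; the names `limit_period`, `extra_betas`, and `guarded` are hypothetical.

```terraform
# Hypothetical input, restricted to the documented values.
variable "limit_period" {
  type    = string
  default = "monthly"

  validation {
    condition     = contains(["daily", "monthly", "weekly"], var.limit_period)
    error_message = "The period must be daily, monthly, or weekly."
  }
}

# Hypothetical input: null leaves `betas` unset on the resource.
variable "extra_betas" {
  type    = list(string)
  default = null
}

resource "anthropic_beta_spend_limit" "guarded" {
  amount = "50000"
  scope  = { user = { user_id = "user_01WxYzAbCdEfGhJkMnPqRsTu" } }
  period = var.limit_period
  betas  = var.extra_betas

  lifecycle {
    # Fails any plan that would destroy or replace this limit.
    prevent_destroy = true
  }
}
```

The validation only checks the spelling of the value; it cannot tell whether your organization may use that period. To change `scope` or `period` on purpose, remove `prevent_destroy` first.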

### Read-Only

- `auto_raise` (Attributes) The automatic raise on this limit, or `null` if it has none. Only a Claude Enterprise member's per-user limit can have one. The raise is set when the member's spend-limit increase request is approved automatically, and Anthropic reverts the limit some time after the raise's `expires_at`.

  Setting the limit to a different amount before the revert, through this API or in claude.ai, ends the raise permanently: this field becomes `null` and the limit is not reverted, even if a later write sets the raised amount again. Setting the same amount leaves the raise in place, and the limit still reverts. An automatic approval in a later period can start a new raise on the same limit. (see [below for nested schema](#nestedatt--auto_raise))
- `created_at` (String) RFC 3339 datetime at which the spend limit was created.
- `currency` (String) ISO 4217 code of the organization's billing currency. `amount` is expressed in this currency's minor unit.
- `id` (String) Unique tagged ID of the spend limit (`spl_...`).
- `is_enabled` (Boolean) For an `organization` limit, `false` when extra usage is switched off for the organization; `amount` is kept and applies again when extra usage is switched back on. Always `true` for other limits.
- `updated_at` (String) RFC 3339 datetime at which the spend limit was last modified.
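
The read-only attributes can be referenced like any other resource attribute. This sketch reads them from the resource in the Example Usage section; the output name `spend_limit_summary` is hypothetical, and the division by 100 assumes a currency with two decimal places, such as USD.

```terraform
# Hypothetical output that summarizes the configured limit.
output "spend_limit_summary" {
  value = {
    id         = anthropic_beta_spend_limit.example_beta_spend_limit.id
    updated_at = anthropic_beta_spend_limit.example_beta_spend_limit.updated_at

    # Assumes 100 minor units per major unit.
    display = format(
      "%.2f %s",
      tonumber(anthropic_beta_spend_limit.example_beta_spend_limit.amount) / 100,
      anthropic_beta_spend_limit.example_beta_spend_limit.currency,
    )
  }
}
```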

<a id="nestedatt--scope"></a>
### Nested Schema for `scope`

Optional:

- `organization` (Attributes) (see [below for nested schema](#nestedatt--scope--organization))
- `user` (Attributes) Scope type. Always `user` for this scope. (see [below for nested schema](#nestedatt--scope--user))
- `workspace` (Attributes) Scope type. Always `workspace` for this scope. (see [below for nested schema](#nestedatt--scope--workspace))

<a id="nestedatt--scope--organization"></a>
### Nested Schema for `scope.organization`
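
No attributes are listed for this scope, so the sketch below assumes it is selected with an empty object. It also assumes a Claude Console organization with early access and Terraform 1.5 or later for the `check` block; the names `org` and `org_limit_enabled` and the amount are hypothetical.

```terraform
resource "anthropic_beta_spend_limit" "org" {
  amount = "1000000" # Hypothetical: $10,000.00 if the currency is USD.

  # Assumption: an empty object selects the organization scope.
  scope  = { organization = {} }
  period = "monthly"
}

# Emits a warning, without failing the run, when extra usage is switched off.
check "org_limit_enabled" {
  assert {
    condition     = anthropic_beta_spend_limit.org.is_enabled
    error_message = "Extra usage is switched off for this organization."
  }
}
```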


<a id="nestedatt--scope--user"></a>
### Nested Schema for `scope.user`

Optional:

- `user_id` (String) Tagged ID of the member the spend limit applies to.
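
Each `user` limit covers one member, so several members need several resource instances. A minimal sketch with `for_each`, assuming a Claude Enterprise organization; the names `member_limits` and `members` are hypothetical.

```terraform
# Hypothetical input: member ID => amount in minor units.
variable "member_limits" {
  type = map(string)
  default = {
    "user_01WxYzAbCdEfGhJkMnPqRsTu" = "50000"
  }
}

resource "anthropic_beta_spend_limit" "members" {
  # One monthly limit per map entry, keyed by member ID.
  for_each = var.member_limits

  amount = each.value
  scope  = { user = { user_id = each.key } }
  period = "monthly"
}
```

Keying by member ID means that removing one entry deletes only that member's limit.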


<a id="nestedatt--scope--workspace"></a>
### Nested Schema for `scope.workspace`

Optional:

- `workspace_id` (String) Tagged ID of the workspace the spend limit applies to.
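
A workspace limit has the same shape as a user limit. This sketch assumes a Claude Console organization with early access that is allowed to use the `weekly` period; the variable `workspace_id`, the resource name `workspace`, and the amount are hypothetical.

```terraform
# Hypothetical input: the tagged ID of an existing workspace.
variable "workspace_id" {
  type = string
}

resource "anthropic_beta_spend_limit" "workspace" {
  amount = "25000" # Hypothetical: $250.00 if the currency is USD.
  scope  = { workspace = { workspace_id = var.workspace_id } }

  # Assumption: this organization can use weekly limits.
  period = "weekly"
}
```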



<a id="nestedatt--auto_raise"></a>
### Nested Schema for `auto_raise`

Read-Only:

- `expires_at` (String) RFC 3339 datetime at which the raise expires: the start of the limit's next period. The limit keeps the raised amount until Anthropic reverts it some time later, so this can be in the past.
- `reverts_to` (Attributes) What the revert does: restore the member's earlier per-user amount, or remove this limit so an inherited one applies again. (see [below for nested schema](#nestedatt--auto_raise--reverts_to))
- `spend_limit_increase_request_id` (String) Tagged ID (`slir_...`) of the spend-limit increase request whose automatic approval set this limit.
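
Setting the limit to a different `amount` before the revert ends the raise. One way to avoid that in a later apply is Terraform's `ignore_changes` setting. The names `raisable` and `raise_expires_at` are hypothetical.

```terraform
resource "anthropic_beta_spend_limit" "raisable" {
  amount = "50000"
  scope  = { user = { user_id = "user_01WxYzAbCdEfGhJkMnPqRsTu" } }
  period = "monthly"

  lifecycle {
    # After creation, Terraform plans no updates for this attribute.
    ignore_changes = [amount]
  }
}

# Null when the limit has no raise; may be a past datetime otherwise.
output "raise_expires_at" {
  value = try(anthropic_beta_spend_limit.raisable.auto_raise.expires_at, null)
}
```

The trade-off is that edits to `amount` in the configuration are also ignored until the setting is removed.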

<a id="nestedatt--auto_raise--reverts_to"></a>
### Nested Schema for `auto_raise.reverts_to`

Read-Only:

- `amount` (Attributes) Always `amount` for this variant. (see [below for nested schema](#nestedatt--auto_raise--reverts_to--amount))
- `inherited` (Attributes) Always `inherited` for this variant. (see [below for nested schema](#nestedatt--auto_raise--reverts_to--inherited))
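
The two variants can be told apart by checking whether there is an earlier amount to restore. This sketch reads the resource from the Example Usage section; the local and output names are hypothetical.

```terraform
locals {
  raise = anthropic_beta_spend_limit.example_beta_spend_limit.auto_raise

  # try() falls back to null if the lookup fails.
  restored_amount = try(local.raise.reverts_to.amount.amount, null)
}

# Hypothetical output describing what happens at the revert.
output "revert_outcome" {
  value = local.raise == null ? "no raise" : (
    local.restored_amount != null
    ? "restores ${local.restored_amount}"
    : "removes this limit"
  )
}
```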

<a id="nestedatt--auto_raise--reverts_to--amount"></a>
### Nested Schema for `auto_raise.reverts_to.amount`

Read-Only:

- `amount` (String) The per-user limit the member had before the raise, as a non-negative integer decimal string in the minor unit of the limit's `currency`.


<a id="nestedatt--auto_raise--reverts_to--inherited"></a>
### Nested Schema for `auto_raise.reverts_to.inherited`

## Import

Import an existing spend limit by its ID with the [`terraform import` command](https://developer.hashicorp.com/terraform/cli/commands/import), for example:

```shell
terraform import anthropic_beta_spend_limit.example_beta_spend_limit '<spend_limit_id>'
```
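
On Terraform 1.5 or later, an `import` block can express the same import in configuration so that it appears in the plan. A minimal sketch, assuming the resource from the Example Usage section is already declared and the block accepts the same ID as the command:

```terraform
import {
  to = anthropic_beta_spend_limit.example_beta_spend_limit

  # Placeholder: replace with the limit's tagged ID.
  id = "<spend_limit_id>"
}
```

Review the plan before applying: if the configured `scope` or `period` differs from the imported limit, Terraform plans a replacement.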
