---
# generated by https://github.com/hashicorp/terraform-plugin-docs
page_title: "anthropic_beta_telemetry_destination Resource - Anthropic"
subcategory: ""
description: |-
  An OpenTelemetry destination: an OTLP/HTTP endpoint, the request headers sent with every delivery to it, what the exported spans contain, and which workspaces it covers. A destination belongs to an organization. A workspace's spans go to every enabled destination that covers it.
  Write-only arguments are never stored in Terraform state or shown in plan output, and setting one needs Terraform 1.11 or later. Terraform cannot see when a write-only value changes, so to send a new value, also change the argument's _wo_version companion.
---

# anthropic_beta_telemetry_destination (Resource)

An OpenTelemetry destination: an OTLP/HTTP endpoint, the request headers sent with every delivery to it, what the exported spans contain, and which workspaces it covers. A destination belongs to an organization. A workspace's spans go to every enabled destination that covers it.

Write-only arguments are never stored in Terraform state or shown in plan output, and setting one needs Terraform 1.11 or later. Terraform cannot see when a write-only value changes, so to send a new value, also change the argument's `_wo_version` companion.

## Example Usage

```terraform
resource "anthropic_beta_telemetry_destination" "example_beta_telemetry_destination" {
  endpoint_url = "https://gateway.example.com"
  workspaces   = { all = {} }
}
```
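
Most collectors require an authentication header, which you set through the write-only `headers_wo` argument. The following is a minimal sketch, assuming the provider is already configured and the collector accepts a bearer token. The variable name `collector_token`, the resource label, and the display name are hypothetical.

```terraform
terraform {
  # Write-only arguments need Terraform 1.11 or later.
  required_version = ">= 1.11"
}

# Hypothetical variable. `ephemeral` keeps the value out of state and plan files.
variable "collector_token" {
  type      = string
  sensitive = true
  ephemeral = true
}

resource "anthropic_beta_telemetry_destination" "authenticated" {
  display_name = "Primary collector" # Hypothetical name.
  endpoint_url = "https://gateway.example.com"
  workspaces   = { all = {} }

  # Assumption: the collector expects a bearer token in `authorization`.
  headers_wo = {
    authorization = "Bearer ${var.collector_token}"
  }

  # Change this number whenever the token changes so that the new value is sent.
  headers_wo_version = 1
}
```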

<!-- schema generated by tfplugindocs -->
## Schema

### Required

- `endpoint_url` (String) The base URL of your collector's OTLP/HTTP endpoint, for example `https://gateway.example.com`.

  The URL must use `https` and a hostname, not an IP address. The port, if given, must be 443. The URL must not contain a query string, a fragment, or a username and password. At most 2,048 characters.

  A path prefix, such as `/otlp`, is allowed. Don't include the per-signal path (`/v1/traces`), because the API appends it on delivery. If your collector takes traces on another path, also set `traces.endpoint_url`.
- `workspaces` (Attributes) Which of the organization's workspaces the destination covers. (see [below for nested schema](#nestedatt--workspaces))

  `all` covers every current and future workspace. `exclude` does the same but skips the ones you list. `include` covers only the ones you list. On Claude Platform on AWS, `all` and `exclude` apply to every Region.

  If a workspace is added to or removed from the list outside Terraform, the change shows in the plan and the apply undoes it, which can start or stop that workspace's export. If the list is managed outside Terraform, set `lifecycle { ignore_changes = [workspaces] }`. A configuration can list at most 100 workspaces; to cover more, use `all`, or use `exclude` with the workspaces to leave out.

  On Claude Platform on AWS, Terraform needs the `ListAccountTelemetryDestinationWorkspaces` action to read the list; without it, Terraform warns and does not see changes to the list. Terraform sees only the workspaces of your account and Region. An apply that replaces the destination or switches between `all`, `include`, and `exclude` can remove the workspaces that Terraform cannot see from the list, and the plan does not show that removal.
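
The URL rules can be checked before a request reaches the API, and a workspace list managed elsewhere can be left alone. The sketch below does both. The variable name `collector_url` is hypothetical, and the regular expressions only approximate the rules above; the API's own validation remains authoritative.

```terraform
# Hypothetical variable that approximates the documented URL rules.
variable "collector_url" {
  type    = string
  default = "https://gateway.example.com/otlp"

  validation {
    # https only, optional port 443, no credentials, query string, or fragment.
    condition     = can(regex("^https://[^/?#@:]+(:443)?(/[^?#]*)?$", var.collector_url))
    error_message = "Use https, port 443 if any, and no credentials, query string, or fragment."
  }

  validation {
    # Rejects a host made only of digits and dots, such as an IPv4 address.
    condition     = !can(regex("^https://[0-9.]+(:443)?(/|$)", var.collector_url))
    error_message = "Use a hostname, not an IP address."
  }

  validation {
    # The API appends /v1/traces itself, and the URL length is capped.
    condition     = !endswith(var.collector_url, "/v1/traces") && length(var.collector_url) <= 2048
    error_message = "Omit /v1/traces and keep the URL to at most 2,048 characters."
  }
}

resource "anthropic_beta_telemetry_destination" "externally_scoped" {
  endpoint_url = var.collector_url

  # Starts with no workspaces; the list is then managed outside Terraform.
  workspaces = { include = {} }

  lifecycle {
    ignore_changes = [workspaces]
  }
}
```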

### Optional

> **NOTE**: [Write-only arguments](https://developer.hashicorp.com/terraform/language/resources/ephemeral#write-only-arguments) are supported in Terraform 1.11 and later.

- `betas` (List of String) Values to send in the `anthropic-beta` header, in addition to the provider's `betas`. Changing only this list updates the resource in place. If the API stops accepting a value, correct the list and run `terraform apply -refresh=false`.
- `display_name` (String) Human-readable name for the destination, 1 to 255 characters.
- `headers_wo` (Map of String, Sensitive, [Write-only](https://developer.hashicorp.com/terraform/language/resources/ephemeral#write-only-arguments)) Request headers that the API sends with every delivery, typically your collector's authentication header (for example `authorization`).

  The API never returns the values. Reads show only `header_names`.

  At most 20 headers. Names are at most 128 characters, and two names can't differ only in case. Values are printable ASCII, at most 4,096 characters, and can't begin or end with a space. Names and values together are at most 16,384 bytes.

  Reserved names are rejected, for example `host`, `cookie`, `user-agent`, and names that start with `content-`, `proxy-`, `x-forwarded-`, or `anthropic-`. For this check, `_` in a name counts as `-`.

  Terraform doesn't store the header values. To add, change, or remove a header, change the configuration and also change `headers_wo_version`. The provider then sends every configured header and removes any header that is not configured.

  If you change the scheme, host, or port of `endpoint_url`, change `headers_wo_version` in the same apply, or replace the resource (`terraform apply -replace`). If you do neither, the API removes all headers from the destination, `header_names` reads back empty, and the provider does not send the headers again until you change `headers_wo_version`.
- `headers_wo_version` (Number) Terraform never stores `headers_wo`, so it cannot tell when the value changes. Set this to any number and change it whenever `headers_wo` changes: a change sends the configured `headers_wo` to the API in place. The version number itself is not sent to the API.
- `traces` (Attributes) The settings for the traces that the destination receives. If you leave it out, every setting takes its default. (see [below for nested schema](#nestedatt--traces))
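
Because a change to the scheme, host, or port of `endpoint_url` drops the headers unless `headers_wo_version` changes too, one option is to derive the version from those parts of the URL. This is a sketch of that idea, not a pattern the provider requires. The variables, the locals, and the bearer-token format are hypothetical.

```terraform
# Hypothetical inputs.
variable "collector_url" {
  type    = string
  default = "https://gateway.example.com"
}

variable "collector_token" {
  type      = string
  sensitive = true
  ephemeral = true
}

# Increase this when a header is added, changed, or removed.
variable "header_revision" {
  type    = number
  default = 1
}

locals {
  # Scheme, host, and port of the URL, without the path.
  collector_origin = regex("^https://[^/]+", var.collector_url)

  # First 32 bits of a hash of the origin and the revision, as a number.
  header_version = parseint(substr(sha256("${local.collector_origin}|${var.header_revision}"), 0, 8), 16)
}

resource "anthropic_beta_telemetry_destination" "rotating" {
  endpoint_url = var.collector_url
  workspaces   = { all = {} }

  # Assumption: the collector expects a bearer token.
  headers_wo         = { authorization = "Bearer ${var.collector_token}" }
  headers_wo_version = local.header_version
}
```

The token is left out of the hash on purpose: `headers_wo_version` is stored in state, so it can't be derived from an ephemeral value.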

### Read-Only

- `created_at` (String) Time the destination was created.
- `delivery_health` (Attributes) The most recent delivery results for this destination. (see [below for nested schema](#nestedatt--delivery_health))
- `header_names` (List of String) Names of the registered request headers. Header values are write-only and are never returned.
- `id` (String) The unique ID of the destination (`tdst_...`).
- `state` (Attributes) Whether the destination receives deliveries. (see [below for nested schema](#nestedatt--state))

  Terraform does not change `state`. To re-enable a destination after the API disables it, use the Console or the API. `terraform apply -replace` also produces an enabled destination, but it deletes the old one first, so export stops if the API refuses the new one.
- `updated_at` (String) Time of the last change to the destination's configuration or state. Changes to `delivery_health` don't affect it.

  An update that sets a header value always changes `updated_at`, even when the value is the same as before. Adding or removing a single workspace on the destination's list doesn't change it, but an update that changes the list does.
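
Since header values are never returned, `header_names` is the way to confirm from Terraform that headers are still registered. A minimal sketch, assuming the destination is meant to always carry at least one header; the variable, resource label, output name, and check name are hypothetical.

```terraform
# Hypothetical variable.
variable "collector_token" {
  type      = string
  sensitive = true
  ephemeral = true
}

resource "anthropic_beta_telemetry_destination" "checked" {
  endpoint_url       = "https://gateway.example.com"
  workspaces         = { all = {} }
  headers_wo         = { authorization = "Bearer ${var.collector_token}" } # Assumed format.
  headers_wo_version = 1
}

output "destination_id" {
  value = anthropic_beta_telemetry_destination.checked.id
}

# A failed check produces a warning and does not block the apply.
check "headers_registered" {
  assert {
    condition     = length(anthropic_beta_telemetry_destination.checked.header_names) > 0
    error_message = "No headers are registered. Change headers_wo_version to send them again."
  }
}
```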

<a id="nestedatt--workspaces"></a>
### Nested Schema for `workspaces`

Optional:

- `all` (Attributes) (see [below for nested schema](#nestedatt--workspaces--all))
- `exclude` (Attributes) (see [below for nested schema](#nestedatt--workspaces--exclude))
- `include` (Attributes) (see [below for nested schema](#nestedatt--workspaces--include))

<a id="nestedatt--workspaces--all"></a>
### Nested Schema for `workspaces.all`


<a id="nestedatt--workspaces--exclude"></a>
### Nested Schema for `workspaces.exclude`

Optional:

- `workspace_ids` (Set of String) The IDs of the workspaces on the destination's list (`wrkspc_...`), at most 100. Without IDs, `include` covers no workspace and `exclude` covers all of them. The order of the IDs does not matter. An archived workspace can't be added. An archived workspace already on the list can stay, but replacing the destination fails until you remove it from the configuration.
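
A minimal sketch of `exclude`, which suits organizations that want new workspaces covered automatically. The variable name and resource label are hypothetical, and you supply the real `wrkspc_...` IDs.

```terraform
# Hypothetical variable holding the workspaces to leave out.
variable "excluded_workspace_ids" {
  type = set(string)
}

resource "anthropic_beta_telemetry_destination" "all_but_some" {
  endpoint_url = "https://gateway.example.com"

  # Covers every current and future workspace except the listed ones.
  workspaces = {
    exclude = {
      workspace_ids = var.excluded_workspace_ids
    }
  }
}
```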


<a id="nestedatt--workspaces--include"></a>
### Nested Schema for `workspaces.include`

Optional:

- `workspace_ids` (Set of String) The IDs of the workspaces on the destination's list (`wrkspc_...`), at most 100. Without IDs, `include` covers no workspace and `exclude` covers all of them. The order of the IDs does not matter. An archived workspace can't be added. An archived workspace already on the list can stay, but replacing the destination fails until you remove it from the configuration.
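
A minimal sketch of `include`, with a validation that mirrors the 100-workspace limit and flags an empty list, which would cover no workspace. The variable name and resource label are hypothetical.

```terraform
# Hypothetical variable holding the only workspaces to export.
variable "included_workspace_ids" {
  type = set(string)

  validation {
    # Assumption: an empty list is a mistake in this configuration.
    condition     = length(var.included_workspace_ids) >= 1 && length(var.included_workspace_ids) <= 100
    error_message = "List between 1 and 100 workspace IDs."
  }
}

resource "anthropic_beta_telemetry_destination" "selected" {
  endpoint_url = "https://gateway.example.com"

  workspaces = {
    include = {
      workspace_ids = var.included_workspace_ids
    }
  }
}
```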



<a id="nestedatt--traces"></a>
### Nested Schema for `traces`

Optional:

- `content_mode` (String) What the exported spans contain. Available values: `metadata_only`, `content`. `content` adds model prompts, responses, and tool inputs and outputs.

  Defaults to `metadata_only` on create. On update, `null` sets `metadata_only`.

  In Terraform, if you remove `content_mode` from the configuration, the destination keeps its current value, so a destination set to `content` keeps exporting content. To go back, set `content_mode = "metadata_only"` explicitly.
- `enabled` (Boolean) Whether the destination receives traces. Defaults to `true` on create. It cannot be `null`.

  In Terraform, if you remove `enabled` from the configuration, the destination keeps its current value. To turn traces back on, set `enabled = true` explicitly.
- `endpoint_url` (String) The full URL of your collector's traces endpoint, for a collector that takes traces on a path other than `/v1/traces`. The API posts traces to it exactly as given and appends nothing.

  The rules for the destination's `endpoint_url` also apply here, except that any path is allowed. This URL must have the same scheme, host, and port as the destination's `endpoint_url`. At most 2,048 characters.

  On create, `null` is the same as leaving it out. On update, `null` removes it, and the API then posts traces to the destination's `endpoint_url` with `/v1/traces` appended. Changing only this URL keeps the registered headers.
- `max_content_bytes` (Number) The maximum number of bytes of content that one exported span can contain, from 1 up to the API's maximum. `null` sets no bound, so only the API's maximum applies.

  On create, leaving it out is the same as `null`. If the value is above the API's maximum, the error states that maximum.
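
The sketch below sets three of the `traces` arguments for a collector with a custom path. The path `/ingest/spans` and the resource label are hypothetical.

```terraform
resource "anthropic_beta_telemetry_destination" "with_content" {
  endpoint_url = "https://gateway.example.com"
  workspaces   = { all = {} }

  traces = {
    enabled = true

    # Exports prompts, responses, and tool inputs and outputs.
    # To stop, set "metadata_only"; removing this line keeps "content".
    content_mode = "content"

    # Hypothetical path. Same scheme, host, and port as endpoint_url above.
    endpoint_url = "https://gateway.example.com/ingest/spans"
  }
}
```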


<a id="nestedatt--delivery_health"></a>
### Nested Schema for `delivery_health`

Read-Only:

- `traces` (Attributes) The most recent results of span deliveries to this destination. (see [below for nested schema](#nestedatt--delivery_health--traces))

<a id="nestedatt--delivery_health--traces"></a>
### Nested Schema for `delivery_health.traces`

Read-Only:

- `last_error` (String) A message that describes the most recent failed delivery to the destination, or `null` if no delivery has failed yet.

  Examples are `temporary DNS failure`, `TLS failure`, `timeout`, `connection failure`, `invalid address`, `HTTP error (status 503)`, and `redirect (status 301)`. The message is `invalid address` both for a hostname that doesn't exist and for an address that isn't publicly routable. It never contains the endpoint's response body, a header value, a network address, or TLS details.

  `last_error` and `last_error_at` always change together. A later successful delivery doesn't clear them. If `last_success_at` is later than `last_error_at`, a delivery has succeeded since this failure.

  See the [OpenTelemetry export guide](https://platform.claude.com/docs/en/manage-claude/opentelemetry/api#delivery-errors) to learn the likely cause of each error.
- `last_error_at` (String) Time of the failure that `last_error` describes, or `null` if no delivery has failed yet. Changes together with `last_error`.
- `last_success_at` (String) Time of the most recent successful delivery to the destination, or `null` if no delivery has succeeded yet.



<a id="nestedatt--state"></a>
### Nested Schema for `state`

Read-Only:

- `disabled` (Attributes) (see [below for nested schema](#nestedatt--state--disabled))
- `enabled` (Attributes) (see [below for nested schema](#nestedatt--state--enabled))

<a id="nestedatt--state--disabled"></a>
### Nested Schema for `state.disabled`

Read-Only:

- `reason` (Attributes) Whether a caller or the API disabled the destination and, if the API did, why. (see [below for nested schema](#nestedatt--state--disabled--reason))

<a id="nestedatt--state--disabled--reason"></a>
### Nested Schema for `state.disabled.reason`

Read-Only:

- `caller` (Attributes) (see [below for nested schema](#nestedatt--state--disabled--reason--caller))
- `invalid_address` (Attributes) (see [below for nested schema](#nestedatt--state--disabled--reason--invalid_address))
- `redirect` (Attributes) (see [below for nested schema](#nestedatt--state--disabled--reason--redirect))
- `sustained_failure` (Attributes) (see [below for nested schema](#nestedatt--state--disabled--reason--sustained_failure))

<a id="nestedatt--state--disabled--reason--caller"></a>
### Nested Schema for `state.disabled.reason.caller`


<a id="nestedatt--state--disabled--reason--invalid_address"></a>
### Nested Schema for `state.disabled.reason.invalid_address`


<a id="nestedatt--state--disabled--reason--redirect"></a>
### Nested Schema for `state.disabled.reason.redirect`


<a id="nestedatt--state--disabled--reason--sustained_failure"></a>
### Nested Schema for `state.disabled.reason.sustained_failure`




<a id="nestedatt--state--enabled"></a>
### Nested Schema for `state.enabled`

## Import

Import an existing destination by its ID with the [`terraform import` command](https://developer.hashicorp.com/terraform/cli/commands/import), for example:

```shell
terraform import anthropic_beta_telemetry_destination.example_beta_telemetry_destination '<destination_id>'
```
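
The same import can likely be declared in configuration with an `import` block, so that it shows in the plan. This is a sketch, assuming the provider accepts the same ID format there as on the command line. Replace `<destination_id>` with the real ID, and set the resource arguments to match the existing destination.

```terraform
import {
  to = anthropic_beta_telemetry_destination.example_beta_telemetry_destination
  # Assumption: same ID format as the CLI command.
  id = "<destination_id>"
}

resource "anthropic_beta_telemetry_destination" "example_beta_telemetry_destination" {
  # Placeholder values; match them to the existing destination.
  endpoint_url = "https://gateway.example.com"
  workspaces   = { all = {} }
}
```

Header values are never returned by the API, so an import cannot recover them; only `header_names` is read back.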
