---
# generated by https://github.com/hashicorp/terraform-plugin-docs
page_title: "anthropic_beta_tunnel Resource - Anthropic"
subcategory: ""
description: |-
  An MCP tunnel, which lets Anthropic reach MCP servers inside a private network. MCP server URLs whose host is a subdomain of the tunnel's domain go through it. A tunnel refuses MCP traffic until it has a certificate (anthropic_beta_tunnel_certificate).
  Authenticate with a workload identity federation token that has the workspace:manage_tunnels or org:admin scope. The API refuses API keys and credentials from ant auth login. A tunnel belongs to the workspace of that token. Tunnels work only for organizations that Anthropic has enabled.
  The tunnel's token is not an attribute, so Terraform does not store it. Get it from the Console or the API.
---

# anthropic_beta_tunnel (Resource)

An MCP tunnel, which lets Anthropic reach MCP servers inside a private network. MCP server URLs whose host is a subdomain of the tunnel's `domain` go through it. A tunnel refuses MCP traffic until it has a certificate (`anthropic_beta_tunnel_certificate`).

Authenticate with a workload identity federation token that has the `workspace:manage_tunnels` or `org:admin` scope. The API refuses API keys and credentials from `ant auth login`. A tunnel belongs to the workspace of that token. Tunnels work only for organizations that Anthropic has enabled.

The tunnel's token is not an attribute, so Terraform does not store it. Get it from the Console or the API.

## Example Usage

```terraform
resource "anthropic_beta_tunnel" "example_beta_tunnel" {
  display_name = "Internal MCP servers"
}
```
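
To send extra `anthropic-beta` header values for one tunnel, set `betas`. This is a minimal sketch, assuming the provider is already configured. The `extra_betas` variable and the `with_betas` resource name are hypothetical, and the default is empty because the values the API accepts are not listed here.

```terraform
# Hypothetical variable: extra anthropic-beta header values for this tunnel.
variable "extra_betas" {
  type    = list(string)
  default = []
}

# Hypothetical resource name.
resource "anthropic_beta_tunnel" "with_betas" {
  display_name = "Internal MCP servers"

  # Sent in addition to mcp-tunnels-2026-06-22 and the provider's betas.
  betas = var.extra_betas
}
```

Changing only `extra_betas` updates the tunnel in place, so its `id` and `domain` stay the same.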

<!-- schema generated by tfplugindocs -->
## Schema

### Optional

- `betas` (List of String) Values to send in the `anthropic-beta` header, in addition to `mcp-tunnels-2026-06-22` (always sent) and the provider's `betas`. Changing only this list updates the resource in place. If the API stops accepting a value, correct the list and run `terraform apply -refresh=false`.
- `deletion_protection` (Boolean) Whether Terraform refuses to destroy or replace the tunnel (either action archives it). Defaults to `true`. To destroy or replace the tunnel, set this to `false` and apply that change first.
- `display_name` (String) Human-readable name for the tunnel (1-255 characters). It cannot be updated in place: changing it replaces (destroys and re-creates) the tunnel. The new tunnel has a new `id`, `domain` and token, and no certificates. By default, `deletion_protection` refuses the replacement.
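
Because `deletion_protection` must be `false` before Terraform destroys or replaces the tunnel, a rename takes two applies. One way to manage this is sketched below, assuming the provider is already configured. The `allow_tunnel_replacement` variable and the `protected` resource name are hypothetical.

```terraform
# Hypothetical switch: false by default, so the tunnel stays protected.
variable "allow_tunnel_replacement" {
  type    = bool
  default = false
}

# Hypothetical resource name.
resource "anthropic_beta_tunnel" "protected" {
  # Changing this value replaces the tunnel.
  display_name = "Internal MCP servers"

  # Protection is on unless the switch is set to true.
  deletion_protection = !var.allow_tunnel_replacement
}
```

First run `terraform apply -var='allow_tunnel_replacement=true'` with `display_name` unchanged. Then edit `display_name` and run the same command again. A final `terraform apply` without the `-var` option turns protection back on. The new tunnel refuses MCP traffic until it has its own certificate.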

### Read-Only

- `archived_at` (String) RFC 3339 datetime string indicating when the tunnel was archived. Null if it is not archived.
- `created_at` (String) RFC 3339 datetime string indicating when the tunnel was created.
- `domain` (String) Anthropic-assigned hostname for the tunnel. MCP server URLs whose host is a subdomain of this value are routed through the tunnel. Globally unique and never reused, even after the tunnel is archived.
- `id` (String) Unique identifier for the tunnel, prefixed with `tnl_`.
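
The read-only `domain` can be used to build a URL that is routed through the tunnel. This is a minimal sketch, assuming the provider is already configured. The `routed` resource name, the output names, the `https` scheme, the `tools` subdomain label and the `/mcp` path are hypothetical; use the values your MCP server needs.

```terraform
# Hypothetical resource name.
resource "anthropic_beta_tunnel" "routed" {
  display_name = "Internal MCP servers"
}

# Hypothetical output: the tunnel identifier, prefixed with tnl_.
output "tunnel_id" {
  value = anthropic_beta_tunnel.routed.id
}

# Hypothetical output: the host is a subdomain of the tunnel's domain.
# The scheme, the "tools" label and the "/mcp" path are assumptions.
output "mcp_server_url" {
  value = "https://tools.${anthropic_beta_tunnel.routed.domain}/mcp"
}
```

Referencing `domain` instead of hard-coding it keeps the URL correct after a replacement, since the new tunnel gets a new `domain` and the old one is never reused.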

## Import

Import an existing tunnel by its ID with the [`terraform import` command](https://developer.hashicorp.com/terraform/cli/commands/import), for example:

```shell
terraform import anthropic_beta_tunnel.example_beta_tunnel '<tunnel_id>'
```
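
In Terraform v1.5.0 and later, an `import` block can express the same import in configuration. This sketch assumes the block accepts the same tunnel ID as the command; `<tunnel_id>` is a placeholder and the `display_name` value is an example.

```terraform
# Assumption: the ID is the same value passed to terraform import.
import {
  to = anthropic_beta_tunnel.example_beta_tunnel
  id = "<tunnel_id>"
}

resource "anthropic_beta_tunnel" "example_beta_tunnel" {
  # Example value: set it to the existing tunnel's name.
  display_name = "Internal MCP servers"
}
```

Run `terraform plan` before applying. If `display_name` differs from the existing tunnel's name, the change requires replacing the tunnel, and `deletion_protection` refuses a replacement by default.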
