---
# generated by https://github.com/hashicorp/terraform-plugin-docs
page_title: "anthropic_beta_tunnel_certificate Resource - Anthropic"
subcategory: ""
description: |-
  A CA certificate attached to a tunnel. The server certificate of the gateway in your network must chain to it. A tunnel holds at most two non-archived certificates, so that one can replace the other without a gap in service.
  The API accepts the same credentials and organizations as it does for anthropic_beta_tunnel.
---

# anthropic_beta_tunnel_certificate (Resource)

A CA certificate attached to a tunnel. The server certificate of the gateway in your network must chain to it. A tunnel holds at most two non-archived certificates, so that one can replace the other without a gap in service.

The API accepts the same credentials and organizations as it does for `anthropic_beta_tunnel`.

## Example Usage

```terraform
variable "tunnel_ca_pem" {
  type        = string
  description = "PEM of the CA certificate that your gateway's server certificate chains to."
}

resource "anthropic_beta_tunnel_certificate" "example_beta_tunnel_certificate" {
  tunnel_id          = anthropic_beta_tunnel.example_beta_tunnel.id
  ca_certificate_pem = var.tunnel_ca_pem

  # When the certificate changes, register the new one before archiving the old one.
  lifecycle {
    create_before_destroy = true
  }
}
```
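With `create_before_destroy`, the old certificate is archived in the same apply that registers the new one. If your gateway needs time to switch to a server certificate issued by the new CA, one option is to use the two-certificate allowance for a staged rotation. The following is a minimal sketch; the variables `tunnel_id` and `tunnel_ca_pems` and the resource name `staged` are hypothetical names chosen for illustration.

```terraform
# Hypothetical input: ID of an existing tunnel (tnl_...).
variable "tunnel_id" {
  type = string
}

# Hypothetical input: one PEM per CA, keyed by a stable label of your choice.
variable "tunnel_ca_pems" {
  type = map(string)

  validation {
    # Zero certificates refuses MCP traffic; more than two exceeds the tunnel limit.
    condition     = length(var.tunnel_ca_pems) >= 1 && length(var.tunnel_ca_pems) <= 2
    error_message = "Provide one or two CA certificates."
  }
}

# One certificate resource per map entry.
resource "anthropic_beta_tunnel_certificate" "staged" {
  for_each = var.tunnel_ca_pems

  tunnel_id          = var.tunnel_id
  ca_certificate_pem = each.value
}
```

To rotate with this sketch, add the new CA under a new key and apply, move the gateway to a server certificate that chains to the new CA, then remove the old key and apply again. It omits `create_before_destroy` because replacing an entry while two are registered would briefly need a third certificate, which the limit would presumably reject.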

<!-- schema generated by tfplugindocs -->
## Schema

### Required

- `ca_certificate_pem` (String) PEM-encoded X.509 CA certificate. Must contain exactly one certificate and no private-key material. Maximum 8KB.

A tunnel with no certificate refuses MCP traffic, so set `lifecycle { create_before_destroy = true }` to replace its only certificate without a gap.
Changing it to a different certificate replaces (destroys and re-creates) the resource.
- `tunnel_id` (String) ID of the tunnel (`tnl_...`).
Cannot be updated in place: changing it replaces (destroys and re-creates) the resource.
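The constraints on `ca_certificate_pem` can be approximated before any API call with variable validation. This sketch extends the `tunnel_ca_pem` variable from the example usage; it assumes that 8 KB means 8192 bytes, and it matches only PEM header text, so it does not prove that the certificate parses or is a CA.

```terraform
variable "tunnel_ca_pem" {
  type        = string
  description = "PEM of the CA certificate that your gateway's server certificate chains to."

  validation {
    # Count certificate headers; a bundle or chain has more than one.
    condition     = length(regexall("-----BEGIN CERTIFICATE-----", var.tunnel_ca_pem)) == 1
    error_message = "The PEM must contain exactly one certificate."
  }

  validation {
    # Matches headers such as "BEGIN PRIVATE KEY" and "BEGIN RSA PRIVATE KEY".
    condition     = length(regexall("PRIVATE KEY-----", var.tunnel_ca_pem)) == 0
    error_message = "The PEM must not contain private-key material."
  }

  validation {
    # Assumption: 8 KB = 8192 bytes. length() counts characters, which
    # approximates the byte count for ASCII PEM text.
    condition     = length(var.tunnel_ca_pem) <= 8192
    error_message = "The PEM must be at most 8 KB."
  }
}
```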

### Optional

- `betas` (List of String) Values to send in the `anthropic-beta` header, in addition to `mcp-tunnels-2026-06-22` (always sent) and the provider's `betas`. Changing only this list updates the resource in place. If the API stops accepting a value, correct the list and run `terraform apply -refresh=false`.
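A minimal sketch of setting `betas` on one resource. The header value `example-beta-value` is a placeholder rather than a real beta, the resource name `with_betas` is hypothetical, and the tunnel and variable are assumed to be those from the example usage.

```terraform
resource "anthropic_beta_tunnel_certificate" "with_betas" {
  tunnel_id          = anthropic_beta_tunnel.example_beta_tunnel.id
  ca_certificate_pem = var.tunnel_ca_pem

  # Placeholder value (hypothetical). mcp-tunnels-2026-06-22 is always sent,
  # so it does not need to be listed here.
  betas = ["example-beta-value"]
}
```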

### Read-Only

- `archived_at` (String) RFC 3339 datetime string indicating when the certificate was archived, or `null` if it is still in the trusted set.
- `created_at` (String) RFC 3339 datetime string indicating when the certificate was registered.
- `expires_at` (String) RFC 3339 datetime string indicating when the certificate expires, or `null` if it does not expire.
- `fingerprint` (String) Lowercase hex SHA-256 fingerprint of the certificate's DER encoding.
- `id` (String) Unique identifier for the certificate, prefixed with `tcrt_`.
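One possible use of these attributes is to expose the fingerprint and warn before the certificate expires. This sketch assumes Terraform 1.5 or later (for `check` blocks and `plantimestamp()`) and the resource from the example usage; the 30-day window and the local, output, and check names are arbitrary choices for illustration.

```terraform
locals {
  # Hypothetical shorthand for the example resource's expiry (may be null).
  tunnel_ca_expires_at = anthropic_beta_tunnel_certificate.example_beta_tunnel_certificate.expires_at
}

# Compare this value with the SHA-256 fingerprint of your local CA certificate.
output "tunnel_ca_fingerprint" {
  value = anthropic_beta_tunnel_certificate.example_beta_tunnel_certificate.fingerprint
}

check "tunnel_ca_not_expiring" {
  assert {
    # Passes when there is no expiry, or when expiry is later than
    # plan time plus 720 hours (30 days, an arbitrary window).
    condition = (
      local.tunnel_ca_expires_at == null
      ? true
      : timecmp(local.tunnel_ca_expires_at, timeadd(plantimestamp(), "720h")) > 0
    )
    error_message = "The tunnel CA certificate expires within 30 days."
  }
}
```

A failed `check` assertion produces a warning rather than an error, so it does not block the apply that rotates the certificate.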

## Import

Import is supported using an ID of the form `<tunnel_id>/<certificate_id>`.

For example, with the [`terraform import` command](https://developer.hashicorp.com/terraform/cli/commands/import):

```shell
terraform import anthropic_beta_tunnel_certificate.example_beta_tunnel_certificate '<tunnel_id>/<certificate_id>'
```
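On Terraform 1.5 or later, the same import can likely be written as an `import` block, which lets you preview it in a plan. This sketch assumes that the block takes the same composite ID as the command and that the resource from the example usage is already in your configuration.

```terraform
import {
  to = anthropic_beta_tunnel_certificate.example_beta_tunnel_certificate

  # Assumption: same ID format as the CLI. Replace both placeholders
  # with the tunnel ID (tnl_...) and the certificate ID (tcrt_...).
  id = "<tunnel_id>/<certificate_id>"
}
```

Review the plan before applying: if `ca_certificate_pem` in your configuration holds a different certificate from the imported one, the resource is replaced.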
