---
# generated by https://github.com/hashicorp/terraform-plugin-docs
page_title: "anthropic_beta_vault Resource - Anthropic"
subcategory: ""
description: |-
  A vault that stores credentials for use by agents during sessions.
---

# anthropic_beta_vault (Resource)

A vault that stores credentials for use by agents during sessions.

## Example Usage

```terraform
resource "anthropic_beta_vault" "example_beta_vault" {
  display_name = "Example vault"
  metadata     = { environment = "production" }
}
```

<!-- schema generated by tfplugindocs -->
## Schema

### Required

- `display_name` (String) Human-readable name for the vault. 1-255 characters.
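If the name comes from an input variable, the length limit can be checked before any API call is made. This is a minimal sketch: the variable name `vault_display_name` and the resource label `named` are hypothetical.

```terraform
# Hypothetical input variable that feeds `display_name`.
variable "vault_display_name" {
  type    = string
  default = "Example vault"

  validation {
    condition     = length(var.vault_display_name) >= 1 && length(var.vault_display_name) <= 255
    error_message = "The vault display name must be 1-255 characters."
  }
}

# Hypothetical resource label.
resource "anthropic_beta_vault" "named" {
  display_name = var.vault_display_name
}
```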

### Optional

- `betas` (List of String) Values to send in the `anthropic-beta` header, in addition to `managed-agents-2026-04-01` (always sent) and the provider's `betas`. Changing only this list updates the resource in place. If the API stops accepting a value, correct the list and run `terraform apply -refresh=false`.
- `deletion_protection` (Boolean) Whether Terraform refuses to destroy or replace the vault (both operations delete it). Defaults to `true`. To destroy or replace the vault, set this to `false` and apply that change first.
- `metadata` (Map of String) Arbitrary key-value metadata to attach to the vault. Maximum 16 pairs, with keys up to 64 characters and values up to 512 characters.
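One possible way to drive the optional arguments from input variables is sketched here, with the `metadata` limits checked locally. The variable names and the resource label `configured` are hypothetical.

```terraform
# Hypothetical variable: extra `anthropic-beta` header values.
# Null leaves `betas` unset; `managed-agents-2026-04-01` is always sent.
variable "vault_betas" {
  type    = list(string)
  default = null
}

# Hypothetical variable: matches the provider default of `true`.
variable "vault_deletion_protection" {
  type    = bool
  default = true
}

# Hypothetical variable: mirrors the documented metadata limits.
variable "vault_metadata" {
  type    = map(string)
  default = { environment = "production" }

  validation {
    condition     = length(var.vault_metadata) <= 16
    error_message = "Vault metadata is limited to 16 pairs."
  }

  validation {
    condition = alltrue([
      for key, value in var.vault_metadata :
      length(key) <= 64 && length(value) <= 512
    ])
    error_message = "Keys are limited to 64 characters and values to 512 characters."
  }
}

# Hypothetical resource label.
resource "anthropic_beta_vault" "configured" {
  display_name        = "Example vault"
  betas               = var.vault_betas
  deletion_protection = var.vault_deletion_protection
  metadata            = var.vault_metadata
}
```

With this layout, removing the vault takes two steps: run `terraform apply -var="vault_deletion_protection=false"` to record the change, then run `terraform destroy -var="vault_deletion_protection=false"`, keeping in mind that `destroy` removes everything the configuration manages.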

### Read-Only

- `archived_at` (String) When the vault was archived. Null if not archived.
- `created_at` (String) When the vault was created, as an RFC 3339 timestamp.
- `id` (String) The unique ID of the vault (`vlt_...`).
- `updated_at` (String) When the vault was last updated, as an RFC 3339 timestamp.
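The read-only attributes can be referenced like any other resource attribute. As a minimal sketch, assuming the `example_beta_vault` resource from Example Usage is in the same module, these outputs (their names are hypothetical) expose the ID, the creation date, and the archive state.

```terraform
# Hypothetical output: the `vlt_...` ID of the vault.
output "vault_id" {
  value = anthropic_beta_vault.example_beta_vault.id
}

# Hypothetical output: `formatdate` accepts RFC 3339 input, so the
# timestamp can be reduced to a calendar date.
output "vault_created_on" {
  value = formatdate("YYYY-MM-DD", anthropic_beta_vault.example_beta_vault.created_at)
}

# Hypothetical output: `archived_at` is null unless the vault is archived.
output "vault_is_archived" {
  value = anthropic_beta_vault.example_beta_vault.archived_at != null
}
```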

## Import

An existing vault can be imported by its ID with the [`terraform import` command](https://developer.hashicorp.com/terraform/cli/commands/import), for example:

```shell
terraform import anthropic_beta_vault.example_beta_vault '<vault_id>'
```
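
In Terraform v1.5.0 and later, the same import can likely be written as an `import` block, which lets it be reviewed in a plan first. This sketch assumes the block takes the same `<vault_id>` value as the CLI command.

```terraform
import {
  to = anthropic_beta_vault.example_beta_vault
  # Assumption: same ID as the CLI import; replace the placeholder.
  id = "<vault_id>"
}

# The resource block the existing vault is imported into.
resource "anthropic_beta_vault" "example_beta_vault" {
  display_name = "Example vault"
  metadata     = { environment = "production" }
}
```

If the arguments differ from the existing vault's values, expect `terraform plan` to propose changes alongside the import.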
