---
# generated by https://github.com/hashicorp/terraform-plugin-docs
page_title: "anthropic_beta_vault_credential Resource - Anthropic"
subcategory: ""
description: |-
  A credential stored in a vault. Sensitive fields are never returned in responses.
  Write-only arguments are never stored in Terraform state or shown in plan output, and setting one needs Terraform 1.11 or later. Terraform cannot see when a write-only value changes, so to send a new value, also change the argument's _wo_version companion.
---

# anthropic_beta_vault_credential (Resource)

A credential stored in a vault. Sensitive fields are never returned in responses.

Write-only arguments are never stored in Terraform state or shown in plan output, and setting one needs Terraform 1.11 or later. Terraform cannot see when a write-only value changes, so to send a new value, also change the argument's `_wo_version` companion.

## Example Usage

```terraform
resource "anthropic_beta_vault_credential" "example_beta_vault_credential" {
  vault_id = anthropic_beta_vault.example_beta_vault.id
  auth = {
    static_bearer = {
      token_wo         = "bearer_exampletoken"
      token_wo_version = 1
      mcp_server_url   = "https://example-server.modelcontextprotocol.io/sse"
    }
  }
  display_name = "Example credential"
  metadata     = { environment = "production" }
}
```
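
Rotating a write-only value takes two changes: a new secret and a new `_wo_version`. The following is a minimal sketch that reuses the vault from the example above; the variable `mcp_token` and the resource name `rotated` are hypothetical.

```terraform
terraform {
  # Write-only arguments need Terraform 1.11 or later.
  required_version = ">= 1.11.0"
}

# Hypothetical input. `ephemeral` keeps the value out of plan and state files.
variable "mcp_token" {
  type      = string
  sensitive = true
  ephemeral = true
}

resource "anthropic_beta_vault_credential" "rotated" {
  vault_id = anthropic_beta_vault.example_beta_vault.id
  auth = {
    static_bearer = {
      mcp_server_url = "https://example-server.modelcontextprotocol.io/sse"
      token_wo       = var.mcp_token

      # Changed from 1 to 2 so that Terraform sends the new token.
      token_wo_version = 2
    }
  }
}
```

The new token can be supplied through the `TF_VAR_mcp_token` environment variable. If the token changes but `token_wo_version` does not, Terraform has no difference to detect and the new token is not sent.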

<!-- schema generated by tfplugindocs -->
## Schema

### Required

- `auth` (Attributes) Authentication configuration for the credential. (see [below for nested schema](#nestedatt--auth))
- `vault_id` (String) Identifier of the vault to create the credential in.
Cannot be updated in place: changing it replaces (destroys and re-creates) the resource.

### Optional

- `betas` (List of String) Values to send in the `anthropic-beta` header, in addition to `managed-agents-2026-04-01` (always sent) and the provider's `betas`. Changing only this list updates the resource in place. If the API stops accepting a value, correct the list and run `terraform apply -refresh=false`.
- `display_name` (String) Human-readable name for the credential. Up to 255 characters.
- `metadata` (Map of String) Arbitrary key-value metadata to attach to the credential. Up to 16 pairs, with keys up to 64 characters and values up to 512 characters.
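
The optional arguments can be combined as in this sketch. The beta value `example-beta-2026-01-01`, the metadata pairs, and the resource name `with_options` are hypothetical placeholders.

```terraform
resource "anthropic_beta_vault_credential" "with_options" {
  vault_id = anthropic_beta_vault.example_beta_vault.id
  auth = {
    static_bearer = {
      token_wo         = "bearer_exampletoken"
      token_wo_version = 1
      mcp_server_url   = "https://example-server.modelcontextprotocol.io/sse"
    }
  }

  # Hypothetical beta value. `managed-agents-2026-04-01` is always sent,
  # so it does not need to be listed here.
  betas = ["example-beta-2026-01-01"]

  display_name = "Example credential" # Up to 255 characters.

  # Hypothetical pairs; up to 16 are allowed.
  metadata = {
    environment = "production"
    owner       = "platform-team"
  }
}
```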

### Read-Only

- `archived_at` (String) When the credential was archived. Null if not archived.
- `created_at` (String) When the credential was created, as an RFC 3339 timestamp.
- `id` (String) The unique ID of the credential (`vcrd_...`).
- `updated_at` (String) When the credential was last updated, as an RFC 3339 timestamp.

<a id="nestedatt--auth"></a>
### Nested Schema for `auth`

Optional:

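- `environment_variable` (Attributes) A named secret substituted into the agent's outbound requests. (see [below for nested schema](#nestedatt--auth--environment_variable))
- `mcp_oauth` (Attributes) An OAuth access token for an MCP server, with optional token refresh. (see [below for nested schema](#nestedatt--auth--mcp_oauth))
- `static_bearer` (Attributes) A static bearer token for an MCP server. (see [below for nested schema](#nestedatt--auth--static_bearer))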

<a id="nestedatt--auth--environment_variable"></a>
### Nested Schema for `auth.environment_variable`

Optional:

- `injection_location` (Attributes) Where in the outbound request the secret value may be substituted. (see [below for nested schema](#nestedatt--auth--environment_variable--injection_location))
- `networking` (Attributes) Outbound hosts for which the secret value is substituted. (see [below for nested schema](#nestedatt--auth--environment_variable--networking))
- `secret_name` (String) Name of the environment variable.
Cannot be updated in place: changing it replaces (destroys and re-creates) the resource.
- `secret_value_wo` (String, Sensitive, [Write-only](https://developer.hashicorp.com/terraform/language/resources/ephemeral#write-only-arguments)) The secret to substitute into the agent's outbound requests. It's write-only and never returned in responses.
- `secret_value_wo_version` (Number) Terraform never stores `secret_value_wo`, so it cannot tell when the value changes. Set this to any number and change it whenever `secret_value_wo` changes: a change sends the configured `secret_value_wo` to the API in place. The version number itself is not sent to the API.
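
A minimal sketch of an environment variable credential, showing which arguments replace the resource and which update it in place. The variable `example_api_key`, the secret name `EXAMPLE_API_KEY`, and the resource name are hypothetical.

```terraform
# Hypothetical input holding the secret.
variable "example_api_key" {
  type      = string
  sensitive = true
  ephemeral = true
}

resource "anthropic_beta_vault_credential" "env_example" {
  vault_id = anthropic_beta_vault.example_beta_vault.id
  auth = {
    environment_variable = {
      # Hypothetical name. Changing it replaces the resource.
      secret_name = "EXAMPLE_API_KEY"

      # Change the version to send a new secret in place.
      secret_value_wo         = var.example_api_key
      secret_value_wo_version = 1

      networking = {
        limited = {
          allowed_hosts = ["api.example.com"]
        }
      }
    }
  }
}
```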

<a id="nestedatt--auth--environment_variable--injection_location"></a>
### Nested Schema for `auth.environment_variable.injection_location`

Optional:

- `body` (Boolean) Substitute when the placeholder appears in the request body. Defaults to `false` when `header` is `true`.
- `header` (Boolean) Substitute when the placeholder appears in a request header value. Defaults to `false` when `body` is `true`.
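
Because each flag defaults to `false` when the other is `true`, setting only `header = true` should keep the secret out of request bodies. A sketch under that reading; the secret name, its value, and the resource name are hypothetical.

```terraform
resource "anthropic_beta_vault_credential" "header_only" {
  vault_id = anthropic_beta_vault.example_beta_vault.id
  auth = {
    environment_variable = {
      # Hypothetical name and placeholder value.
      secret_name             = "EXAMPLE_API_KEY"
      secret_value_wo         = "example-secret"
      secret_value_wo_version = 1

      # `body` is omitted, so it defaults to false.
      injection_location = {
        header = true
      }

      networking = {
        limited = {
          allowed_hosts = ["api.example.com"]
        }
      }
    }
  }
}
```

To substitute the secret in both places, set `header` and `body` to `true` explicitly.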


<a id="nestedatt--auth--environment_variable--networking"></a>
### Nested Schema for `auth.environment_variable.networking`

Optional:

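- `limited` (Attributes) Substitute the secret only in requests to the hosts in `allowed_hosts`. (see [below for nested schema](#nestedatt--auth--environment_variable--networking--limited))
- `unrestricted` (Attributes) Substitute the secret without restricting the destination host. (see [below for nested schema](#nestedatt--auth--environment_variable--networking--unrestricted))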

<a id="nestedatt--auth--environment_variable--networking--limited"></a>
### Nested Schema for `auth.environment_variable.networking.limited`

Optional:

- `allowed_hosts` (List of String) The destination hosts of the outbound requests that the credential's secret is substituted into.

  Each entry is a bare hostname (`api.example.com`), an IPv4 address (`192.0.2.1`), or a `*.` wildcard (`*.example.com`). URLs, ports, paths, and IPv6 addresses aren't accepted. The list can have up to 16 entries.
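
Some of these rules can be checked before any API call with variable validation. This sketch uses a hypothetical variable `allowed_hosts` and only approximates the API's own checks: it rejects any entry containing `:` or `/`, which covers URLs, ports, paths, and IPv6 addresses.

```terraform
# Hypothetical variable, for use as networking.limited.allowed_hosts.
variable "allowed_hosts" {
  type = list(string)

  # One entry of each accepted form: hostname, IPv4 address, wildcard.
  default = ["api.example.com", "192.0.2.1", "*.example.com"]

  validation {
    condition     = length(var.allowed_hosts) <= 16
    error_message = "The list can have up to 16 entries."
  }

  validation {
    # regex() fails when there is no match, so can() is true only for
    # entries that contain ":" or "/".
    condition     = alltrue([for host in var.allowed_hosts : !can(regex("[:/]", host))])
    error_message = "URLs, ports, paths, and IPv6 addresses are not accepted."
  }
}
```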


<a id="nestedatt--auth--environment_variable--networking--unrestricted"></a>
### Nested Schema for `auth.environment_variable.networking.unrestricted`
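
This object has no attributes, so the sketch below assumes it is selected by assigning an empty object. The secret name, its value, and the resource name are hypothetical.

```terraform
resource "anthropic_beta_vault_credential" "any_host" {
  vault_id = anthropic_beta_vault.example_beta_vault.id
  auth = {
    environment_variable = {
      # Hypothetical name and placeholder value.
      secret_name             = "EXAMPLE_API_KEY"
      secret_value_wo         = "example-secret"
      secret_value_wo_version = 1

      networking = {
        # Assumption: an empty object selects this option.
        unrestricted = {}
      }
    }
  }
}
```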




<a id="nestedatt--auth--mcp_oauth"></a>
### Nested Schema for `auth.mcp_oauth`

Optional:

- `access_token_wo` (String, Sensitive, [Write-only](https://developer.hashicorp.com/terraform/language/resources/ephemeral#write-only-arguments)) The OAuth access token to send to the MCP server.
- `access_token_wo_version` (Number) Terraform never stores `access_token_wo`, so it cannot tell when the value changes. Set this to any number and change it whenever `access_token_wo` changes: a change sends the configured `access_token_wo` to the API in place. The version number itself is not sent to the API.
- `expires_at` (String) When `access_token_wo` expires, as an RFC 3339 timestamp. Must be in the future. When you change `access_token_wo`, also set `expires_at` to the new token's expiry; otherwise the new token keeps the old expiry.
- `mcp_server_url` (String, Sensitive) URL of the MCP server this credential authenticates against.
Cannot be updated in place: changing it replaces (destroys and re-creates) the resource.
- `refresh` (Attributes) Refresh token configuration, if the credential supports token refresh.
Cannot be added or removed in place: configuring or removing it replaces (destroys and re-creates) the resource. (see [below for nested schema](#nestedatt--auth--mcp_oauth--refresh))
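
When rotating an access token by hand, three values move together: the token, its version, and its expiry. A minimal sketch without `refresh`; both variables and the resource name are hypothetical.

```terraform
# Hypothetical inputs, supplied together at each rotation.
variable "mcp_access_token" {
  type      = string
  sensitive = true
  ephemeral = true
}

variable "mcp_access_token_expires_at" {
  type        = string
  description = "Future RFC 3339 timestamp, for example 2030-01-01T00:00:00Z."
}

resource "anthropic_beta_vault_credential" "oauth_example" {
  vault_id = anthropic_beta_vault.example_beta_vault.id
  auth = {
    mcp_oauth = {
      mcp_server_url = "https://example-server.modelcontextprotocol.io/sse"

      # Update all three when issuing a new token.
      access_token_wo         = var.mcp_access_token
      access_token_wo_version = 1
      expires_at              = var.mcp_access_token_expires_at
    }
  }
}
```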

<a id="nestedatt--auth--mcp_oauth--refresh"></a>
### Nested Schema for `auth.mcp_oauth.refresh`

Required:

- `client_id` (String) The OAuth client ID to use when refreshing the access token.
Cannot be updated in place: changing it replaces (destroys and re-creates) the resource.
- `refresh_token_wo` (String, Sensitive, [Write-only](https://developer.hashicorp.com/terraform/language/resources/ephemeral#write-only-arguments)) The OAuth refresh token that the API uses to get a new access token when the current one expires.
- `token_endpoint` (String, Sensitive) Token endpoint URL used to refresh the access token.
Cannot be updated in place: changing it replaces (destroys and re-creates) the resource.
- `token_endpoint_auth` (Attributes) How the client authenticates to `token_endpoint`. (see [below for nested schema](#nestedatt--auth--mcp_oauth--refresh--token_endpoint_auth))

Optional:

- `refresh_token_wo_version` (Number) Terraform never stores `refresh_token_wo`, so it cannot tell when the value changes. Set this to any number and change it whenever `refresh_token_wo` changes: a change sends the configured `refresh_token_wo` to the API in place. The version number itself is not sent to the API.
- `resource` (String) OAuth resource indicator.
Cannot be updated in place: changing it replaces (destroys and re-creates) the resource.
- `scope` (String) OAuth scope for the refresh request.
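
A minimal sketch of a refreshable credential for a client without a client secret. The client ID, token endpoint URL, scope, token values, and resource name are hypothetical, and the sketch assumes `none` is selected with an empty object.

```terraform
resource "anthropic_beta_vault_credential" "oauth_refresh" {
  vault_id = anthropic_beta_vault.example_beta_vault.id
  auth = {
    mcp_oauth = {
      mcp_server_url          = "https://example-server.modelcontextprotocol.io/sse"
      access_token_wo         = "example-access-token" # Placeholder.
      access_token_wo_version = 1

      refresh = {
        # Hypothetical values. Changing either replaces the resource.
        client_id      = "example-client-id"
        token_endpoint = "https://auth.example.com/oauth/token"

        refresh_token_wo         = "example-refresh-token" # Placeholder.
        refresh_token_wo_version = 1
        scope                    = "read" # Hypothetical scope.

        token_endpoint_auth = {
          # Assumption: an empty object selects this option.
          none = {}
        }
      }
    }
  }
}
```

Adding or removing the whole `refresh` object replaces the resource, so it is worth deciding on refresh support before the first apply.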

<a id="nestedatt--auth--mcp_oauth--refresh--token_endpoint_auth"></a>
### Nested Schema for `auth.mcp_oauth.refresh.token_endpoint_auth`

Optional:

- `client_secret_basic` (Attributes) Cannot be added or removed in place: configuring or removing it replaces (destroys and re-creates) the resource. (see [below for nested schema](#nestedatt--auth--mcp_oauth--refresh--token_endpoint_auth--client_secret_basic))
- `client_secret_post` (Attributes) Cannot be added or removed in place: configuring or removing it replaces (destroys and re-creates) the resource. (see [below for nested schema](#nestedatt--auth--mcp_oauth--refresh--token_endpoint_auth--client_secret_post))
- `none` (Attributes) Cannot be updated in place: changing it replaces (destroys and re-creates) the resource. (see [below for nested schema](#nestedatt--auth--mcp_oauth--refresh--token_endpoint_auth--none))

<a id="nestedatt--auth--mcp_oauth--refresh--token_endpoint_auth--client_secret_basic"></a>
### Nested Schema for `auth.mcp_oauth.refresh.token_endpoint_auth.client_secret_basic`

Optional:

- `client_secret_wo` (String, Sensitive, [Write-only](https://developer.hashicorp.com/terraform/language/resources/ephemeral#write-only-arguments)) The OAuth client secret, sent to `token_endpoint` with HTTP Basic authentication.
- `client_secret_wo_version` (Number) Terraform never stores `client_secret_wo`, so it cannot tell when the value changes. Set this to any number and change it whenever `client_secret_wo` changes: a change sends the configured `client_secret_wo` to the API in place. The version number itself is not sent to the API.


<a id="nestedatt--auth--mcp_oauth--refresh--token_endpoint_auth--client_secret_post"></a>
### Nested Schema for `auth.mcp_oauth.refresh.token_endpoint_auth.client_secret_post`

Optional:

- `client_secret_wo` (String, Sensitive, [Write-only](https://developer.hashicorp.com/terraform/language/resources/ephemeral#write-only-arguments)) The OAuth client secret, sent to `token_endpoint` in the POST body.
- `client_secret_wo_version` (Number) Terraform never stores `client_secret_wo`, so it cannot tell when the value changes. Set this to any number and change it whenever `client_secret_wo` changes: a change sends the configured `client_secret_wo` to the API in place. The version number itself is not sent to the API.
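
For a client that authenticates with a secret, the configuration might look like this sketch. The variable `oauth_client_secret`, the client ID, token endpoint URL, token values, and resource name are hypothetical.

```terraform
# Hypothetical input holding the client secret.
variable "oauth_client_secret" {
  type      = string
  sensitive = true
  ephemeral = true
}

resource "anthropic_beta_vault_credential" "oauth_confidential" {
  vault_id = anthropic_beta_vault.example_beta_vault.id
  auth = {
    mcp_oauth = {
      mcp_server_url          = "https://example-server.modelcontextprotocol.io/sse"
      access_token_wo         = "example-access-token" # Placeholder.
      access_token_wo_version = 1

      refresh = {
        # Hypothetical client, endpoint, and refresh token.
        client_id                = "example-client-id"
        token_endpoint           = "https://auth.example.com/oauth/token"
        refresh_token_wo         = "example-refresh-token"
        refresh_token_wo_version = 1

        token_endpoint_auth = {
          # Sends the secret to token_endpoint in the POST body.
          client_secret_post = {
            client_secret_wo         = var.oauth_client_secret
            client_secret_wo_version = 1
          }
        }
      }
    }
  }
}
```

`client_secret_basic` takes the same two arguments but uses HTTP Basic authentication. Switching between the two replaces the resource, whereas changing `client_secret_wo_version` sends a new secret in place.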


<a id="nestedatt--auth--mcp_oauth--refresh--token_endpoint_auth--none"></a>
### Nested Schema for `auth.mcp_oauth.refresh.token_endpoint_auth.none`





<a id="nestedatt--auth--static_bearer"></a>
### Nested Schema for `auth.static_bearer`

Optional:

- `mcp_server_url` (String, Sensitive) URL of the MCP server this credential authenticates against.
Cannot be updated in place: changing it replaces (destroys and re-creates) the resource.
- `token_wo` (String, Sensitive, [Write-only](https://developer.hashicorp.com/terraform/language/resources/ephemeral#write-only-arguments)) The static bearer token to send to the MCP server, such as an API key or personal access token.
- `token_wo_version` (Number) Terraform never stores `token_wo`, so it cannot tell when the value changes. Set this to any number and change it whenever `token_wo` changes: a change sends the configured `token_wo` to the API in place. The version number itself is not sent to the API.

## Import

Import an existing credential with the [`terraform import` command](https://developer.hashicorp.com/terraform/cli/commands/import), using the vault ID and credential ID separated by a slash:

```shell
terraform import anthropic_beta_vault_credential.example_beta_vault_credential '<vault_id>/<credential_id>'
```
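
The same import can also be written declaratively with an `import` block, which lets it appear in a plan first. This sketch assumes the block accepts the same ID format as the command and targets the resource from the example usage.

```terraform
import {
  to = anthropic_beta_vault_credential.example_beta_vault_credential

  # Assumption: same ID format as the CLI command. Replace both placeholders.
  id = "<vault_id>/<credential_id>"
}
```

Sensitive fields are never returned in responses, so an import cannot recover the secret; review the plan before applying.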
