---
# generated by https://github.com/hashicorp/terraform-plugin-docs
page_title: "anthropic_beta_workspace Resource - Anthropic"
subcategory: ""
description: |-
  A workspace, with the arguments that are still in beta. It's the same workspace that anthropic_workspace manages. This type adds inference_data_privacy, which attaches External Storage. Manage a workspace with one of the two types, not both.
  To move a workspace here from anthropic_workspace, add a removed block with lifecycle { destroy = false } for the old address and an import block for the new one. Before Terraform 1.7, run terraform state rm on the old address and terraform import on the new one instead. Changing only the type in the resource block doesn't move the workspace: that plan fails while deletion_protection is on, and otherwise it archives the workspace and creates another.
---

# anthropic_beta_workspace (Resource)

A workspace, with the arguments that are still in beta. It's the same workspace that `anthropic_workspace` manages. This type adds `inference_data_privacy`, which attaches External Storage. Manage a workspace with one of the two types, not both.

To move a workspace here from `anthropic_workspace`, add a `removed` block with `lifecycle { destroy = false }` for the old address and an `import` block for the new one. Before Terraform 1.7, run `terraform state rm` on the old address and `terraform import` on the new one instead. Changing only the type in the `resource` block doesn't move the workspace: that plan fails while `deletion_protection` is on, and otherwise it archives the workspace and creates another.
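
A minimal sketch of the move on Terraform 1.7 or later, assuming a hypothetical old address `anthropic_workspace.example` whose `resource` block has already been deleted from the configuration. The address `anthropic_beta_workspace.example` is also hypothetical, and `<workspace_id>` stands for the ID of the existing workspace.

```terraform
# Drop the old address from state without archiving the workspace.
# "example" is a hypothetical resource name.
removed {
  from = anthropic_workspace.example

  lifecycle {
    destroy = false
  }
}

# Adopt the same workspace under the new type.
import {
  to = anthropic_beta_workspace.example
  id = "<workspace_id>" # placeholder: the existing workspace's ID
}

resource "anthropic_beta_workspace" "example" {
  # Copy the arguments from the old resource block.
  name = "Workspace Name"
}
```

Before applying, check that the plan shows an import and no destroy. The `removed` and `import` blocks can be deleted once the apply succeeds.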

## Example Usage

```terraform
resource "anthropic_beta_workspace" "example_beta_workspace" {
  name          = "Workspace Name"
  display_color = "#6C5BB9"
  betas         = ["efs-2026-10-01"]
  tags = {
    env  = "prod"
    team = "platform"
  }
  inference_data_privacy = {
    safeguards_storage = {
      external = {
        external_storage_id = anthropic_beta_external_storage.example_beta_external_storage.id
      }
    }
  }
}
```

<!-- schema generated by tfplugindocs -->
## Schema

### Required

- `name` (String) Name of the Workspace.

### Optional

- `betas` (List of String) Values to send in the `anthropic-beta` header, in addition to the provider's `betas`. Changing only this list updates the resource in place. If the API stops accepting a value, correct the list and run `terraform apply -refresh=false`.
- `data_residency` (Attributes) Data residency configuration for the workspace. If omitted, defaults to `workspace_geo: "us"`, `allowed_inference_geos: "unrestricted"`, and `default_inference_geo: "global"`.
Removing it from the configuration keeps the current value. (see [below for nested schema](#nestedatt--data_residency))
- `deletion_protection` (Boolean) Whether Terraform refuses to destroy or replace the workspace. Destroying or replacing a workspace archives it. Defaults to `true`. To destroy or replace the workspace, set this to `false` and apply that change first.
- `display_color` (String) Hex color code representing the Workspace in the Anthropic Console.
- `external_key_id` (String) ID of the customer-managed encryption key (CMEK) configuration to use for this Workspace. Setting this field requires CMEK to be enabled for your organization. When set, data stored for this Workspace is encrypted with the referenced key. Create key configurations with the External Keys API.

  On Claude Platform on AWS, the value for an AWS KMS key is the key's ARN, and your organization's own key must be a single-Region key in the same Region as the Workspace. If that key is outside the Workspace's AWS account, it can be attached only by updating an active Workspace. On that platform the key is validated against this Workspace when it is attached, so a key-policy problem is reported as an error on this request.

  This field is write-once: once a key is attached to a Workspace, it cannot be detached or replaced, and a plan that changes the value fails. To rotate key material, rotate the underlying key on your cloud KMS; the `external_key_id` stays the same.

  To use a different value, create a new workspace as another `anthropic_beta_workspace` resource and move over to it. A value that is not known until apply, such as the `id` of a resource that the same plan creates, passes the plan. If it turns out to differ from the value already set, the apply fails and the workspace stays as it is.

  A workspace and its key must have the same user profile, or both must have none.
- `inference_data_privacy` (Attributes) Where the Workspace's retained inference data and transcript copies go, and whether Anthropic's human review applies.

  To use this argument, put `efs-2026-10-01` in `betas`. Without it, an apply that sets this argument fails, and Terraform reads no value for it.

  Anthropic must have enabled your organization for External Storage before you set `transcripts_storage` or an `external` `safeguards_storage`, and for human review control before you set `human_review`. Otherwise the apply fails with a 400.

  To set this argument, use an OAuth token or an API key that belongs to a user or a service account. An Admin API key can only set `safeguards_storage` to `none`, and only if the organization is on zero data retention and the change doesn't detach storage.

  To attach External Storage, write `safeguards_storage = { external = { external_storage_id = "estrg_..." } }`. `transcripts_storage` takes the same form, and you can set either one without the other. To detach, set the member to `{ internal = {} }`. With zero data retention, set `safeguards_storage` to `{ none = {} }` instead. An attach or a detach takes effect some time after the apply.

  Terraform manages only the members that you set. If you take a member or the whole block out of the configuration, the workspace keeps the values it has, and Terraform plans no change. (see [below for nested schema](#nestedatt--inference_data_privacy))
- `tags` (Map of String) User-defined tags as string key-value pairs. Keys may not begin with `anthropic`.
- `user_profile_id` (String) ID of a user profile to attach to the Workspace. Every inference request through the Workspace must then name this user profile; the API rejects a request that names none or a different one. The user profile can't be replaced or removed later: a plan that changes this value once it is set fails. The user profile also can't be deleted until every Workspace that has it is archived.

  To use a different value, create a new workspace as another `anthropic_beta_workspace` resource and move over to it. A value that is not known until apply, such as the `id` of a resource that the same plan creates, passes the plan. If it turns out to differ from the value already set, the apply fails and the workspace stays as it is.

  A workspace and its key must have the same user profile, or both must have none.
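
Because `external_key_id` and `user_profile_id` are write-once, switching keys means running two workspaces side by side for a while. A minimal sketch of that pattern follows; the variables and the resource names `current` and `next` are hypothetical, and it assumes both keys have the user profile in `var.user_profile_id`.

```terraform
# Hypothetical inputs: IDs of resources that already exist.
variable "current_key_id" {
  type = string
}

variable "next_key_id" {
  type = string
}

variable "user_profile_id" {
  type = string
}

# The existing workspace keeps its key; that value can't change.
resource "anthropic_beta_workspace" "current" {
  name            = "Workspace Name"
  external_key_id = var.current_key_id
  user_profile_id = var.user_profile_id

  # Apply this change on its own before removing this block.
  deletion_protection = false
}

# The new workspace uses the new key. Assumes the key has the same user profile.
resource "anthropic_beta_workspace" "next" {
  name            = "Workspace Name (new key)"
  external_key_id = var.next_key_id
  user_profile_id = var.user_profile_id
}
```

After your workloads have moved to `next`, removing the `current` block and applying archives the old workspace.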

### Read-Only

- `archived_at` (String) RFC 3339 datetime string indicating when the Workspace was archived, or `null` if the Workspace is not archived.
- `compartment_id` (String) Identifier for this Workspace's encryption compartment. When you configure an
AWS KMS customer-managed encryption key (CMEK) that isn't bound to a user
profile, reference this value in your KMS key-policy condition so the key is
scoped to this compartment. On GCP and Azure, Anthropic enforces the compartment
binding automatically; you do not need to reference this value in your key
configuration. See the CMEK integration guide for the required key
configuration; unless your organization is on Claude Platform on AWS, it
includes a separate value used during key validation. On Claude Platform on AWS
there is no separate validation value: your organization's own key is validated
against this Workspace's own value when it is attached, so if its key policy
uses the compartment condition, add this value to it before attaching the key.
- `created_at` (String) RFC 3339 datetime string indicating when the Workspace was created.
- `id` (String) ID of the Workspace.
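
On Claude Platform on AWS, a key policy that uses the compartment condition needs `compartment_id` before the key is attached, so one way to order the work is in two applies. This is a sketch under that assumption; the variable `kms_key_arn`, the output name, and the resource name `example` are hypothetical.

```terraform
# Hypothetical input: leave null for the first apply, set it for the second.
variable "kms_key_arn" {
  type    = string
  default = null
}

resource "anthropic_beta_workspace" "example" {
  name = "Workspace Name"

  # null leaves the argument unset, so no key is attached yet.
  external_key_id = var.kms_key_arn
}

# Read this value and add it to the KMS key-policy condition.
output "workspace_compartment_id" {
  value = anthropic_beta_workspace.example.compartment_id
}
```

Apply once without `kms_key_arn`, add the output to the key policy as the CMEK integration guide describes, then apply again with the key's ARN.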

<a id="nestedatt--data_residency"></a>
### Nested Schema for `data_residency`

Optional:

- `allowed_inference_geos` (List of String) Permitted inference geo values. Set a list of specific geos, or the one-element list `["unrestricted"]` (the API value `"unrestricted"`) to allow all geos. Defaults to unrestricted if omitted.
Removing it from the configuration keeps the current value.
- `default_inference_geo` (String) Default inference geo applied when requests omit the parameter. Defaults to `"global"` if omitted. Must be a member of `allowed_inference_geos` unless `allowed_inference_geos` is `["unrestricted"]`.
Available values: "global", "us".
Removing it from the configuration keeps the current value.
- `workspace_geo` (String) Geographic region for workspace data storage. Defaults to `"us"` if omitted.
Available values: "us".
This value can only be set when the resource is created: a plan that changes it fails.
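
A minimal sketch of a workspace restricted to the `us` geo, showing that `default_inference_geo` has to appear in `allowed_inference_geos`. The resource name `us_only` is hypothetical.

```terraform
# "us_only" is a hypothetical resource name.
resource "anthropic_beta_workspace" "us_only" {
  name = "Workspace Name"

  data_residency = {
    workspace_geo = "us" # can only be set at creation

    # Use ["unrestricted"] instead to allow all geos.
    allowed_inference_geos = ["us"]

    # Must be in the list above, so the default "global" would not be valid here.
    default_inference_geo = "us"
  }
}
```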


<a id="nestedatt--inference_data_privacy"></a>
### Nested Schema for `inference_data_privacy`

Optional:

- `human_review` (Attributes) Whether Anthropic's human review applies to the Workspace. `disabled` needs Anthropic's approval. If you leave this argument out, a new workspace gets `enabled` and an existing workspace keeps the value it has. (see [below for nested schema](#nestedatt--inference_data_privacy--human_review))
- `safeguards_storage` (Attributes) Where the data that Anthropic's safeguards systems retain for the Workspace goes. `external` sends it, once the attach takes effect, to the External Storage that `external_storage_id` names. `internal` means no External Storage: the data goes to Anthropic's storage or, on a cloud provider's platform, to that provider's storage. Organizations with zero data retention must use the Console to change to `internal`. For these organizations, `none` turns retention off and detaches this field's External Storage, while changing to `external` turns retention on. If an existing Workspace can't change to `external`, create a new one with that storage. If you leave this argument out, a new workspace gets `internal` (`none` with zero data retention) and an existing workspace keeps the value it has. (see [below for nested schema](#nestedatt--inference_data_privacy--safeguards_storage))
- `transcripts_storage` (Attributes) Where copies of the Workspace's transcripts and its cases (Anthropic's safety findings about those transcripts) go. `external` sends them, once the attach takes effect, to the External Storage that `external_storage_id` names. `internal` means no External Storage, so no copies are made. If you leave this argument out, a new workspace gets `internal` and an existing workspace keeps the value it has. (see [below for nested schema](#nestedatt--inference_data_privacy--transcripts_storage))
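
A minimal sketch that attaches External Storage for both kinds of data, assuming your organization is enabled for External Storage. The variables and the resource name `example` are hypothetical.

```terraform
# Hypothetical inputs: External Storage IDs, which start with "estrg_".
variable "safeguards_storage_id" {
  type = string
}

variable "transcripts_storage_id" {
  type = string
}

resource "anthropic_beta_workspace" "example" {
  name  = "Workspace Name"
  betas = ["efs-2026-10-01"] # required for inference_data_privacy

  inference_data_privacy = {
    safeguards_storage = {
      external = { external_storage_id = var.safeguards_storage_id }
    }
    transcripts_storage = {
      external = { external_storage_id = var.transcripts_storage_id }
    }
    # human_review is left out, so Terraform doesn't manage it.
  }
}
```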

<a id="nestedatt--inference_data_privacy--human_review"></a>
### Nested Schema for `inference_data_privacy.human_review`

Optional:

- `type` (String) Available values: "disabled", "enabled".
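
A minimal sketch that turns human review off, assuming Anthropic has enabled your organization for human review control and approved `disabled`. The resource name `example` is hypothetical.

```terraform
# "example" is a hypothetical resource name.
resource "anthropic_beta_workspace" "example" {
  name  = "Workspace Name"
  betas = ["efs-2026-10-01"]

  inference_data_privacy = {
    # Assumes Anthropic has approved "disabled" for the organization.
    human_review = {
      type = "disabled"
    }
  }
}
```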


<a id="nestedatt--inference_data_privacy--safeguards_storage"></a>
### Nested Schema for `inference_data_privacy.safeguards_storage`

Optional:

- `external` (Attributes) (see [below for nested schema](#nestedatt--inference_data_privacy--safeguards_storage--external))
- `internal` (Attributes) (see [below for nested schema](#nestedatt--inference_data_privacy--safeguards_storage--internal))
- `none` (Attributes) (see [below for nested schema](#nestedatt--inference_data_privacy--safeguards_storage--none))
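
Removing `safeguards_storage` from the configuration doesn't detach storage, so a detach has to be written out. The sketch below shows both forms; the resource names are hypothetical, and only one form applies to a given organization.

```terraform
# Organization without zero data retention (hypothetical name).
resource "anthropic_beta_workspace" "standard_retention" {
  name  = "Workspace Name"
  betas = ["efs-2026-10-01"]

  inference_data_privacy = {
    safeguards_storage = { internal = {} } # detach External Storage
  }
}

# Organization with zero data retention (hypothetical name).
resource "anthropic_beta_workspace" "zero_retention" {
  name  = "Workspace Name"
  betas = ["efs-2026-10-01"]

  inference_data_privacy = {
    safeguards_storage = { none = {} } # detach and turn retention off
  }
}
```

An Admin API key can't make a change that detaches storage, so run either apply with an OAuth token or a user or service account API key.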

<a id="nestedatt--inference_data_privacy--safeguards_storage--external"></a>
### Nested Schema for `inference_data_privacy.safeguards_storage.external`

Optional:

- `external_storage_id` (String) The External Storage ID, which starts with `estrg_`. Through Claude Platform on AWS, storage whose `provider_config.type` is `aws` has its bucket ARN as its ID instead: `arn:<partition>:s3:::<bucket_name>`, where `<partition>` is the partition of the bucket's region.
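
A minimal sketch of the bucket ARN form used through Claude Platform on AWS. The variables and the resource name `example` are hypothetical, and the default partition `aws` is an assumption that the bucket is in a commercial AWS region.

```terraform
# Hypothetical inputs describing the bucket behind the External Storage.
variable "bucket_name" {
  type = string
}

variable "aws_partition" {
  type    = string
  default = "aws" # assumption: the bucket is in a commercial AWS region
}

resource "anthropic_beta_workspace" "example" {
  name  = "Workspace Name"
  betas = ["efs-2026-10-01"]

  inference_data_privacy = {
    safeguards_storage = {
      external = {
        # The bucket ARN replaces the usual "estrg_" ID.
        external_storage_id = "arn:${var.aws_partition}:s3:::${var.bucket_name}"
      }
    }
  }
}
```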


<a id="nestedatt--inference_data_privacy--safeguards_storage--internal"></a>
### Nested Schema for `inference_data_privacy.safeguards_storage.internal`


<a id="nestedatt--inference_data_privacy--safeguards_storage--none"></a>
### Nested Schema for `inference_data_privacy.safeguards_storage.none`



<a id="nestedatt--inference_data_privacy--transcripts_storage"></a>
### Nested Schema for `inference_data_privacy.transcripts_storage`

Optional:

- `external` (Attributes) (see [below for nested schema](#nestedatt--inference_data_privacy--transcripts_storage--external))
- `internal` (Attributes) (see [below for nested schema](#nestedatt--inference_data_privacy--transcripts_storage--internal))
- `none` (Attributes) (see [below for nested schema](#nestedatt--inference_data_privacy--transcripts_storage--none))
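
A minimal sketch that stops transcript copies while leaving `safeguards_storage` as it is, assuming your organization is enabled for External Storage. The resource name `example` is hypothetical.

```terraform
# "example" is a hypothetical resource name.
resource "anthropic_beta_workspace" "example" {
  name  = "Workspace Name"
  betas = ["efs-2026-10-01"]

  inference_data_privacy = {
    # No External Storage, so no copies are made once the detach takes effect.
    transcripts_storage = { internal = {} }

    # safeguards_storage is left out, so an existing workspace keeps its value.
  }
}
```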

<a id="nestedatt--inference_data_privacy--transcripts_storage--external"></a>
### Nested Schema for `inference_data_privacy.transcripts_storage.external`

Optional:

- `external_storage_id` (String) The External Storage ID, which starts with `estrg_`. Through Claude Platform on AWS, storage whose `provider_config.type` is `aws` has its bucket ARN as its ID instead: `arn:<partition>:s3:::<bucket_name>`, where `<partition>` is the partition of the bucket's region.


<a id="nestedatt--inference_data_privacy--transcripts_storage--internal"></a>
### Nested Schema for `inference_data_privacy.transcripts_storage.internal`


<a id="nestedatt--inference_data_privacy--transcripts_storage--none"></a>
### Nested Schema for `inference_data_privacy.transcripts_storage.none`

## Import

Import an existing workspace by its ID with the [`terraform import` command](https://developer.hashicorp.com/terraform/cli/commands/import), for example:

```shell
terraform import anthropic_beta_workspace.example_beta_workspace '<workspace_id>'
```
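
On Terraform 1.5 or later, an `import` block does the same thing as part of a normal plan and apply. A minimal sketch, where `<workspace_id>` is a placeholder and the `name` is assumed to match the existing workspace:

```terraform
import {
  to = anthropic_beta_workspace.example_beta_workspace
  id = "<workspace_id>" # placeholder: the existing workspace's ID
}

resource "anthropic_beta_workspace" "example_beta_workspace" {
  # Assumption: matches the existing workspace's name, so the plan doesn't rename it.
  name = "Workspace Name"
}
```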
