---
# generated by https://github.com/hashicorp/terraform-plugin-docs
page_title: "anthropic_compliance_settings Resource - Anthropic"
subcategory: ""
description: |-
  Manages whether the Compliance API is turned on for the organization.
  Destroying this resource removes it from the Terraform state but does not change the setting in the API. To turn the Compliance API off, apply state = { disabled = {} } before you remove the resource.
---

# anthropic_compliance_settings (Resource)

Manages whether the Compliance API is turned on for the organization.

Destroying this resource removes it from the Terraform state but does not change the setting in the API. To turn the Compliance API off, apply `state = { disabled = {} }` before you remove the resource.
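
As a minimal sketch of that order of operations, the configuration for the first of two applies could look like this. It assumes the `anthropic` provider is already configured and that the resource is in your state under the label `example_compliance_settings`; substitute your own label.

```terraform
# Assumption: the provider is configured elsewhere, and this label matches
# the resource already tracked in your Terraform state.

# Step 1: run `terraform apply` with this block to turn the Compliance API off.
resource "anthropic_compliance_settings" "example_compliance_settings" {
  state = { disabled = {} }
}

# Step 2: delete the block above and run `terraform apply` again.
# That apply only drops the resource from state; the setting stays off.
```

The two steps need separate applies. If you delete the block without first applying `disabled`, the Compliance API keeps its current setting and Terraform no longer tracks it.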

## Example Usage

```terraform
resource "anthropic_compliance_settings" "example_compliance_settings" {
  state = { enabled = {} }
}
```

<!-- schema generated by tfplugindocs -->
## Schema

### Required

- `state` (Attributes) Turns the Compliance API on or off. Turning it off stops activity recording, and events missed while it is off can't be recovered. (see [below for nested schema](#nestedatt--state))

<a id="nestedatt--state"></a>
### Nested Schema for `state`

Optional:

- `disabled` (Attributes) Set to `{}` to turn the Compliance API off. (see [below for nested schema](#nestedatt--state--disabled))
- `enabled` (Attributes) Set to `{}` to turn the Compliance API on. (see [below for nested schema](#nestedatt--state--enabled))
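
One way to choose between the two attributes from a single input is sketched here. The variable `compliance_api_enabled` and the label `toggled` are hypothetical, and the sketch sets only one of `enabled` and `disabled` at a time.

```terraform
# Hypothetical input variable; not part of the provider schema.
variable "compliance_api_enabled" {
  type        = bool
  description = "Whether the Compliance API should be turned on."
  default     = true
}

# "toggled" is a hypothetical resource label.
resource "anthropic_compliance_settings" "toggled" {
  # Sets one attribute. A null value leaves the
  # other attribute unset.
  state = {
    enabled  = var.compliance_api_enabled ? {} : null
    disabled = var.compliance_api_enabled ? null : {}
  }
}
```

Defaulting the variable to `true` means activity recording stops only when someone overrides it explicitly, for example with `terraform apply -var="compliance_api_enabled=false"`.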

<a id="nestedatt--state--disabled"></a>
### Nested Schema for `state.disabled`

This object has no attributes.


<a id="nestedatt--state--enabled"></a>
### Nested Schema for `state.enabled`

This object has no attributes.
