---
# generated by https://github.com/hashicorp/terraform-plugin-docs
page_title: "anthropic_external_key Resource - Anthropic"
subcategory: ""
description: |-
  CMEK external key config belonging to the caller's organization.
  Configs are organization-scoped. Workspaces attach to a config; once any
  workspace references it, the provider fields become effectively immutable
  (decrypting existing data requires the config).
---

# anthropic_external_key (Resource)

Customer-managed encryption key (CMEK) external key config belonging to the caller's organization.

Configs are organization-scoped. Workspaces attach to a config; once any
workspace references it, the provider fields become effectively immutable,
because decrypting existing data requires the config.

## Example Usage

```terraform
resource "anthropic_external_key" "example_external_key" {
  provider_config = {
    aws = {
      kms_arn = "arn:aws:kms:us-east-1:111122223333:key/abcd1234-5678-90ab-cdef-000011112222"
    }
  }
}
```

<!-- schema generated by tfplugindocs -->
## Schema

### Required

- `provider_config` (Attributes) The KMS provider and the values that identify the key and authenticate to it.

  It can be changed only while no workspace, active or archived, has this key as its `external_key_id`. Once one does, the plan still shows an update, but the API refuses it and the apply fails. A Google Cloud key's provider and `key_name` can never be changed.

  On Claude Platform on AWS (`platform = "aws"`), a change replaces the key instead of updating it. (see [below for nested schema](#nestedatt--provider_config))
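
Where a change to `provider_config` plans a replacement, Terraform's `prevent_destroy` lifecycle setting can stop it at plan time. A minimal sketch, in which the resource name and the ARN are placeholders:

```terraform
# Hypothetical resource name and placeholder ARN.
resource "anthropic_external_key" "protected" {
  provider_config = {
    aws = {
      kms_arn = "arn:aws:kms:us-east-1:111122223333:key/abcd1234-5678-90ab-cdef-000011112222"
    }
  }

  lifecycle {
    # Rejects any plan that would destroy this resource, including a replacement.
    prevent_destroy = true
  }
}
```

The setting does not block in-place updates, so an update that the API refuses still fails at apply time. It also stops applying if the resource block is removed from the configuration.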

### Optional

- `display_name` (String) Human-friendly display name.
- `geo` (String) Data residency geo. Only `us` is supported.

  It can be changed only while no workspace, active or archived, has this key as its `external_key_id`. Once one does, the plan still shows an update, but the API refuses it and the apply fails.

  Available values: "us".
- `user_profile_id` (String) ID of a user profile to bind the key to. A user profile represents one of your customers: bind a customer's key to that customer's user profile. A key bound to a user profile can only be attached to a workspace that has the same user profile, and the binding cannot be changed later. Omit this field only for your organization's own key, never for a customer's. A key created without a user profile ID cannot be attached to a workspace that has a user profile, and you cannot add one to the key later.

  Cannot be updated in place: changing it replaces (destroys and re-creates) the resource. The API refuses to delete a key that a workspace, active or archived, has as its `external_key_id`. For such a key the plan still shows a replacement, but the apply fails at the delete step, and the key and the workspace stay as they are. To use another user profile, declare another `anthropic_external_key` resource.
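
Because each user profile needs its own key, one option is to create an instance per profile with `for_each`. A minimal sketch, assuming the customer keys are AWS KMS keys; the `customer_keys` variable, the resource name, and the display name format are hypothetical:

```terraform
# Hypothetical input: user profile ID => that customer's KMS key ARN.
variable "customer_keys" {
  type = map(string)
}

# Hypothetical resource name; one instance per user profile.
resource "anthropic_external_key" "customer" {
  for_each = var.customer_keys

  display_name    = "CMEK for ${each.key}"
  geo             = "us"
  user_profile_id = each.key

  provider_config = {
    aws = {
      kms_arn = each.value
    }
  }
}
```

Keying the map by user profile ID means that adding an entry creates a new key and leaves existing keys untouched. Removing an entry plans a delete, which the API refuses while a workspace still references that key.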

### Read-Only

- `attachment` (Attributes) Whether any workspace uses this config to encrypt its data. Live and archived workspaces count (an archived workspace's data remains encrypted under the config); deleted workspaces do not. The encryption path uses only an attached config; an `unattached` config is inert and can be deleted. (see [below for nested schema](#nestedatt--attachment))
- `created_at` (String)
- `id` (String) Identifier of the external key config: a tagged ID prefixed `ekey_`, or, on Claude Platform on AWS, an AWS KMS key's ARN.
- `updated_at` (String)
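
The `id` appears to be the value a workspace stores as its `external_key_id`, so it can be useful to export it. A minimal sketch that reads the `example_external_key` resource from Example Usage; the output name is hypothetical:

```terraform
# Hypothetical output name; reads the resource declared in Example Usage.
output "external_key_id" {
  description = "An ekey_ ID or, on Claude Platform on AWS, a KMS key ARN."
  value       = anthropic_external_key.example_external_key.id
}
```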

<a id="nestedatt--provider_config"></a>
### Nested Schema for `provider_config`

Optional:

- `aws` (Attributes) (see [below for nested schema](#nestedatt--provider_config--aws))
- `azure` (Attributes) (see [below for nested schema](#nestedatt--provider_config--azure))
- `gcp` (Attributes) (see [below for nested schema](#nestedatt--provider_config--gcp))

<a id="nestedatt--provider_config--aws"></a>
### Nested Schema for `provider_config.aws`

Optional:

- `kms_arn` (String) Full ARN of the AWS KMS key. On Claude Platform on AWS, alias ARNs are rejected, and your organization's own key must be a single-Region key.
- `region` (String) AWS region. Derived from `kms_arn` if omitted.
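
The ARN rules for an organization's own key on Claude Platform on AWS can be checked before the API call with variable validation. A minimal sketch, assuming a hypothetical `kms_arn` variable and resource name, and relying on the AWS convention that multi-Region key IDs start with `mrk-`:

```terraform
# Hypothetical variable; the patterns approximate the rules and are not the API's own checks.
variable "kms_arn" {
  type = string

  validation {
    # Key ARNs contain ":key/", while alias ARNs contain ":alias/".
    condition     = can(regex("^arn:aws[a-z-]*:kms:[a-z0-9-]+:[0-9]{12}:key/", var.kms_arn))
    error_message = "Use a KMS key ARN, not an alias ARN."
  }

  validation {
    # Multi-Region key IDs start with "mrk-".
    condition     = !can(regex(":key/mrk-", var.kms_arn))
    error_message = "Use a single-Region KMS key."
  }
}

resource "anthropic_external_key" "aws" {
  provider_config = {
    aws = {
      # region is omitted, so it is derived from the ARN.
      kms_arn = var.kms_arn
    }
  }
}
```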


<a id="nestedatt--provider_config--azure"></a>
### Nested Schema for `provider_config.azure`

Optional:

- `client_id` (String) Azure AD application (client) ID. Omit to use Anthropic's multitenant app. Provide only if using a single-tenant app registration in the customer's directory.
- `key_name` (String) Name of the key within the vault.
- `tenant_id` (String) Azure AD tenant ID.
- `vault_uri` (String) Key Vault data-plane URI: `https://{vault-name}.vault.azure.net` or `https://{hsm-name}.managedhsm.azure.net`.
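
A minimal sketch of an Azure Key Vault config that uses Anthropic's multitenant app. The resource name, tenant ID, vault name, and key name are placeholders:

```terraform
# Hypothetical resource name; all values are placeholders.
resource "anthropic_external_key" "azure" {
  provider_config = {
    azure = {
      tenant_id = "00000000-0000-0000-0000-000000000000"
      vault_uri = "https://example-vault.vault.azure.net"
      key_name  = "example-key"
      # client_id is omitted to use Anthropic's multitenant app.
    }
  }
}
```

For a key in a managed HSM, `vault_uri` would use the `managedhsm.azure.net` form instead.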


<a id="nestedatt--provider_config--gcp"></a>
### Nested Schema for `provider_config.gcp`

Optional:

- `key_name` (String) Full resource name of the Cloud KMS key.
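
A minimal sketch of a Cloud KMS config, assuming `key_name` takes the standard `projects/.../locations/.../keyRings/.../cryptoKeys/...` resource name. The resource name, project, location, key ring, and key are placeholders:

```terraform
# Hypothetical resource name; every path segment value is a placeholder.
resource "anthropic_external_key" "gcp" {
  provider_config = {
    gcp = {
      # Cannot be changed after creation.
      key_name = "projects/example-project/locations/us/keyRings/example-ring/cryptoKeys/example-key"
    }
  }
}
```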



<a id="nestedatt--attachment"></a>
### Nested Schema for `attachment`

Read-Only:

- `attached` (Attributes) (see [below for nested schema](#nestedatt--attachment--attached))
- `unattached` (Attributes) (see [below for nested schema](#nestedatt--attachment--unattached))

<a id="nestedatt--attachment--attached"></a>
### Nested Schema for `attachment.attached`


<a id="nestedatt--attachment--unattached"></a>
### Nested Schema for `attachment.unattached`

## Import

Import an existing external key by its ID with the [`terraform import` command](https://developer.hashicorp.com/terraform/cli/commands/import), for example:

```shell
terraform import anthropic_external_key.example_external_key '<external_key_id>'
```
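
In Terraform 1.5 and later, an `import` block should achieve the same result through a normal plan and apply. A minimal sketch, assuming the `example_external_key` resource from Example Usage is declared and that the block accepts the same ID as the command:

```terraform
import {
  # Target resource declared in Example Usage.
  to = anthropic_external_key.example_external_key
  # Placeholder; assumed to be the same ID the CLI command takes.
  id = "<external_key_id>"
}
```

Reviewing the plan before applying shows whether the declared `provider_config` and `user_profile_id` match the imported key, or whether Terraform would try to update or replace it.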
