---
# generated by https://github.com/hashicorp/terraform-plugin-docs
page_title: "anthropic_federation_issuer Resource - Anthropic"
subcategory: ""
description: |-
  Registered external OIDC identity provider.
  Records an external IdP the organization trusts for the RFC 7523
  jwt-bearer grant. The issuer_url must match the JWT iss claim exactly.
---

# anthropic_federation_issuer (Resource)

Registered external OIDC identity provider.

Records an external IdP the organization trusts for the RFC 7523
jwt-bearer grant. The `issuer_url` must match the JWT `iss` claim exactly.

## Example Usage

```terraform
resource "anthropic_federation_issuer" "example_federation_issuer" {
  issuer_url = "https://token.actions.githubusercontent.com"
  name       = "github-actions"
}
```

<!-- schema generated by tfplugindocs -->
## Schema

### Required

- `issuer_url` (String) The value that the JWT `iss` claim must match exactly.
- `name` (String) Slug identifier (lowercase, digits, hyphens). Unique within the organization; a duplicate name returns 409.
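
The slug rule for `name` can be checked at plan time with a variable validation. This is a minimal sketch: the variable name, resource label, and issuer URL are hypothetical, and the regular expression is an assumption that encodes only the character set listed above (the API may enforce further rules, such as a length limit).

```terraform
# Hypothetical input variable for the issuer slug.
variable "issuer_name" {
  type    = string
  default = "corp-idp"

  validation {
    # Assumed pattern: lowercase letters, digits, and hyphens only.
    condition     = can(regex("^[a-z0-9-]+$", var.issuer_name))
    error_message = "The name must contain only lowercase letters, digits, and hyphens."
  }
}

resource "anthropic_federation_issuer" "validated" {
  # Hypothetical IdP. Must equal the token's `iss` claim character for character.
  issuer_url = "https://idp.example.com"
  name       = var.issuer_name
}
```

The validation cannot detect a duplicate name, since uniqueness is only known to the API.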

### Optional

- `check_jti` (Boolean) Whether the jwt-bearer exchange enforces JTI single-use (replay protection) for tokens from this issuer. Defaults to `true`. Applies only to assertions carrying a `jti` claim; tokens without one are accepted without single-use enforcement. Removing it from the configuration keeps the current value.
- `deletion_protection` (Boolean) Whether Terraform refuses to destroy or replace the federation issuer. Destroying or replacing the issuer archives it. Defaults to `true`. To destroy or replace the issuer, first set this to `false` and apply that change.
- `jwks` (Attributes) How signing keys are obtained. Defaults to OIDC discovery. Removing it from the configuration keeps the current value. (see [below for nested schema](#nestedatt--jwks))
- `max_jwt_lifetime_seconds` (Number) Maximum allowed difference between `iat` and `exp` for assertions from this issuer (1 to 176400 seconds, i.e. up to 49h). Defaults to `3600` (1h). Assertions must carry both `iat` and `exp`; an assertion missing `iat` is rejected. Removing it from the configuration keeps the current value.
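
The scalar options above can be combined as in this sketch, which keeps replay protection on, shortens the accepted token lifetime, and lifts deletion protection ahead of a destroy. The resource label, issuer URL, name, and the 600-second limit are illustrative assumptions.

```terraform
resource "anthropic_federation_issuer" "short_lived" {
  issuer_url = "https://idp.example.com" # hypothetical IdP
  name       = "short-lived-idp"         # hypothetical slug

  # Reject a second use of any assertion that carries a `jti` claim.
  check_jti = true

  # Illustrative value: accept assertions where exp - iat is at most 10 minutes.
  max_jwt_lifetime_seconds = 600

  # Apply this change first; only then can the issuer be destroyed or replaced.
  deletion_protection = false
}
```

Deleting the `max_jwt_lifetime_seconds` line later leaves the limit at 600. To return to the default, set it to `3600` explicitly.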

### Read-Only

- `archived_at` (String) When this issuer was archived. If set, all rules referencing this issuer reject token exchange.
- `archived_by_actor_id` (String) Tagged ID (`user_`/`svac_`) of the actor that archived this issuer.
- `created_at` (String) When this issuer was created.
- `created_by_actor_id` (String) Tagged ID (`user_`/`svac_`) of the actor that created this issuer.
- `id` (String) Tagged ID of the federation issuer.
- `jwks_polling_disabled_at` (String) If set, Anthropic's JWKS poller has paused polling for this issuer after repeated fetch failures. Once the upstream JWKS endpoint is fixed, re-enable polling by sending `jwks_polling_disabled: false` to the issuer update endpoint (POST). An OAuth caller cannot send this when the issuer backs a rule with any scope other than `workspace:developer` or `workspace:inference`; use a Console session instead.
- `poll_status` (Attributes) Live state of Anthropic's JWKS polling for this issuer. Populated on both single-issuer retrieval and list responses, including archived issuers. Typically null for inline-key issuers (no polling), or when poll status is temporarily unavailable or polling has not started yet. (see [below for nested schema](#nestedatt--poll_status))
- `updated_at` (String) When this issuer was last updated.
- `updated_by_actor_id` (String) Tagged ID (`user_`/`svac_`) of the actor that last updated this issuer.
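
Read-only attributes can be exported or asserted on like any other. The sketch below exports the issuer ID and warns when the issuer is archived or its polling is paused. It assumes Terraform 1.5 or later (for `check` blocks) and that unset timestamps appear as `null` in state; the labels, issuer URL, and name are hypothetical.

```terraform
resource "anthropic_federation_issuer" "monitored" {
  issuer_url = "https://idp.example.com" # hypothetical IdP
  name       = "monitored-idp"           # hypothetical slug
}

# Expose the tagged ID to other configurations.
output "federation_issuer_id" {
  value = anthropic_federation_issuer.monitored.id
}

# Assumption: unset timestamps are null. Failed assertions produce warnings.
check "issuer_usable" {
  assert {
    condition     = anthropic_federation_issuer.monitored.archived_at == null
    error_message = "The issuer is archived; rules referencing it reject token exchange."
  }

  assert {
    condition     = anthropic_federation_issuer.monitored.jwks_polling_disabled_at == null
    error_message = "JWKS polling is paused after repeated fetch failures."
  }
}
```

A `check` block reports a warning rather than an error, so a paused poller does not block unrelated changes.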

<a id="nestedatt--jwks"></a>
### Nested Schema for `jwks`

Optional:

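- `discovery` (Attributes) Obtain signing keys through OIDC discovery. (see [below for nested schema](#nestedatt--jwks--discovery))
- `explicit_url` (Attributes) Fetch signing keys from a specified JWKS endpoint. (see [below for nested schema](#nestedatt--jwks--explicit_url))
- `inline` (Attributes) Supply signing keys directly in the configuration. (see [below for nested schema](#nestedatt--jwks--inline))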

<a id="nestedatt--jwks--discovery"></a>
### Nested Schema for `jwks.discovery`

Optional:

- `ca_cert_pem` (String) Optional custom CA (PEM) for TLS verification of the JWKS fetch.
- `discovery_base` (String) Base URL for OIDC discovery. Set this when the discovery URL differs from `issuer_url`.
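
A minimal sketch of discovery against a host that differs from the issuer and uses a private CA. The URLs, name, and PEM file path are hypothetical.

```terraform
resource "anthropic_federation_issuer" "discovery" {
  issuer_url = "https://idp.example.com" # hypothetical `iss` value
  name       = "discovery-idp"           # hypothetical slug

  jwks = {
    discovery = {
      discovery_base = "https://oidc.example.com"

      # Hypothetical local file holding the PEM-encoded CA certificate.
      ca_cert_pem = file("${path.module}/idp-ca.pem")
    }
  }
}
```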


<a id="nestedatt--jwks--explicit_url"></a>
### Nested Schema for `jwks.explicit_url`

Optional:

- `ca_cert_pem` (String) Optional custom CA (PEM) for TLS verification of the JWKS fetch.
- `url` (String) URL of the JWKS endpoint.
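
This sketch points the issuer at a JWKS endpoint directly, which may suit an IdP that does not publish a discovery document. The URLs and name are hypothetical, and it assumes only one of `discovery`, `explicit_url`, and `inline` is set at a time.

```terraform
resource "anthropic_federation_issuer" "explicit" {
  issuer_url = "https://idp.example.com" # hypothetical `iss` value
  name       = "explicit-jwks-idp"       # hypothetical slug

  jwks = {
    # Assumption: the other `jwks` modes are left unset.
    explicit_url = {
      url = "https://idp.example.com/keys/jwks.json" # hypothetical endpoint
    }
  }
}
```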


<a id="nestedatt--jwks--inline"></a>
### Nested Schema for `jwks.inline`

Optional:

- `keys` (String) Inline JWK objects.
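
Because `keys` is a string, the JWK objects have to be serialized. Inline mode takes the array of JWK objects (the `keys` array from the JWKS document, not the wrapper object), so the sketch below extracts that array from a local JWK Set file (`{"keys": [...]}`); the file path, issuer URL, and name are hypothetical.

```terraform
locals {
  # Hypothetical file containing a JWK Set with public keys only.
  jwk_set = jsondecode(file("${path.module}/jwks.json"))
}

resource "anthropic_federation_issuer" "inline" {
  issuer_url = "https://idp.example.com" # hypothetical `iss` value
  name       = "inline-jwks-idp"         # hypothetical slug

  jwks = {
    inline = {
      # The `keys` array from the JWK Set, not the wrapper object.
      keys = jsonencode(local.jwk_set["keys"])
    }
  }
}
```

Inline keys are not polled, so a key rotation at the IdP means updating the file and applying again.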



<a id="nestedatt--poll_status"></a>
### Nested Schema for `poll_status`

Read-Only:

- `consecutive_failures` (Number) Consecutive fetch failures since the last success.
- `last_fetched_at` (String) When the last successful fetch completed.
- `next_poll_at` (String) When the next fetch is scheduled. Null if paused.
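
Since `poll_status` itself can be null, expressions that read its fields need a fallback. This sketch warns when the most recent fetches have failed. It assumes Terraform 1.5 or later, treats a null status as healthy (a choice made for illustration), and uses hypothetical labels, issuer URL, and name.

```terraform
resource "anthropic_federation_issuer" "polled" {
  issuer_url = "https://idp.example.com" # hypothetical IdP
  name       = "polled-idp"              # hypothetical slug
}

locals {
  # try() covers a null poll_status; coalesce() covers a null counter.
  # Assumption: missing data counts as zero failures.
  jwks_failures = coalesce(
    try(anthropic_federation_issuer.polled.poll_status.consecutive_failures, 0),
    0,
  )
}

check "jwks_polling_healthy" {
  assert {
    condition     = local.jwks_failures == 0
    error_message = "JWKS fetches have failed since the last success."
  }
}
```

The value reflects the state as of Terraform's last refresh, not a continuous view of the poller.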

## Import

Import an existing federation issuer with the [`terraform import` command](https://developer.hashicorp.com/terraform/cli/commands/import), for example:

```shell
terraform import anthropic_federation_issuer.example_federation_issuer '<federation_issuer_id>'
```
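
The same import can be written declaratively so that it appears in the plan before it runs. This is a sketch assuming Terraform 1.5 or later and that the `import` block accepts the same ID as the command; replace the placeholder with the issuer's tagged ID.

```terraform
# Assumption: the ID format matches the one used by `terraform import`.
import {
  to = anthropic_federation_issuer.example_federation_issuer
  id = "<federation_issuer_id>"
}

# These arguments should match the existing issuer to avoid a planned change.
resource "anthropic_federation_issuer" "example_federation_issuer" {
  issuer_url = "https://token.actions.githubusercontent.com"
  name       = "github-actions"
}
```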
