---
# generated by https://github.com/hashicorp/terraform-plugin-docs
page_title: "anthropic_federation_rule Resource - Anthropic"
subcategory: ""
description: |-
  Authorization rule binding an external OIDC identity to Anthropic.
  At token exchange, the rule evaluates its match conditions and mints an
  OAuth access token for the resolved target. The token is scoped to a single
  workspace where the rule is enabled; when the rule is enabled for more than
  one, the caller chooses the workspace at exchange time. For rules enabled
  via workspace_ids or applies_to_all_workspaces, the target service account
  must be a member of that workspace (it is implicitly a member of the default
  workspace). Rules carrying only the legacy workspace_id binding do not
  enforce this membership check.
---

# anthropic_federation_rule (Resource)

Authorization rule binding an external OIDC identity to Anthropic.

At token exchange, the rule evaluates its match conditions and mints an
OAuth access token for the resolved target. The token is scoped to a single
workspace where the rule is enabled; when the rule is enabled for more than
one, the caller chooses the workspace at exchange time. For rules enabled
via `workspace_ids` or `applies_to_all_workspaces`, the target service
account must be a member of that workspace (it is implicitly a member of the
default workspace). Rules carrying only the legacy `workspace_id` binding do
not enforce this membership check.

## Example Usage

```terraform
resource "anthropic_federation_rule" "example_federation_rule" {
  issuer_id = "fdis_01SDCCSbTxrXDpWc1phhtcfK"
  match = {
    claims = {
      event_name          = "push"
      ref                 = "refs/heads/main"
      repository_id       = "123456789"
      repository_owner_id = "987654321"
    }
  }
  name        = "prod-deploy-pipeline"
  oauth_scope = "workspace:developer"
  target = {
    service_account = { service_account_id = "svac_01SDCCSbTxrXDpWc1phhtcfK" }
  }
  workspace_id = "wrkspc_01AbCdEfGhJkLmNpQrStUvWx"
}
```
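
A rule can also be enabled for every workspace instead of a single one. The following is a minimal sketch of that variant, assuming the provider is already configured. The resource label `ci_inference` and the rule name `ci-inference` are hypothetical; the IDs are reused from the first example.

```terraform
# Hypothetical resource label and rule name.
resource "anthropic_federation_rule" "ci_inference" {
  issuer_id   = "fdis_01SDCCSbTxrXDpWc1phhtcfK"
  name        = "ci-inference"
  oauth_scope = "workspace:inference"

  match = {
    # No trailing "*", so this is an exact match on the sub claim.
    subject_prefix = "repo:my-org/my-repo:ref:refs/heads/main"
  }

  target = {
    service_account = { service_account_id = "svac_01SDCCSbTxrXDpWc1phhtcfK" }
  }

  # Enables the rule in every workspace, including ones created later,
  # so workspace_id can be omitted.
  applies_to_all_workspaces = true
}
```

Each minted token is still scoped to one workspace, chosen by the caller at exchange time, and the service account must be a member of that workspace.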

<!-- schema generated by tfplugindocs -->
## Schema

### Required

- `issuer_id` (String) Tagged ID of the federation issuer. Cannot be updated in place: changing it replaces (destroys and re-creates) the resource.
- `match` (Attributes) Conditions the verified JWT must satisfy for this rule to apply. At least one of `subject_prefix` (other than a wildcard-only value like `*`), `claims`, or `condition` is required; `audience` alone is not sufficient, and neither is an `iss` entry in `claims` that equals the issuer's own `issuer_url`. (see [below for nested schema](#nestedatt--match))
- `name` (String) Slug identifier (lowercase letters, digits, and hyphens). Must be unique within the organization; a duplicate name returns HTTP 409.
- `oauth_scope` (String) Space-separated OAuth scopes. OAuth callers may only set `workspace:developer` or `workspace:inference`; other scopes (such as `org:admin`) require a Console session.
- `target` (Attributes) Identity that tokens minted via this rule act as. Currently always a `service_account` target. (see [below for nested schema](#nestedatt--target))
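
Changing `issuer_id` forces a replacement, and `deletion_protection` (default `true`) blocks replacements, so moving a rule to another issuer takes two applies. A minimal sketch of that sequence follows. The variable `federation_issuer_id` is hypothetical.

```terraform
# Hypothetical variable holding the issuer ID.
variable "federation_issuer_id" {
  type    = string
  default = "fdis_01SDCCSbTxrXDpWc1phhtcfK"
}

resource "anthropic_federation_rule" "example_federation_rule" {
  # First apply: set this to false and leave issuer_id unchanged.
  deletion_protection = false

  # Second apply: pass the new issuer ID, which replaces the rule.
  issuer_id = var.federation_issuer_id

  # The name is unique within the organization. A duplicate name returns 409.
  name         = "prod-deploy-pipeline"
  oauth_scope  = "workspace:developer"
  workspace_id = "wrkspc_01AbCdEfGhJkLmNpQrStUvWx"

  match = {
    claims = {
      ref           = "refs/heads/main"
      repository_id = "123456789"
    }
  }

  target = {
    service_account = { service_account_id = "svac_01SDCCSbTxrXDpWc1phhtcfK" }
  }
}
```

Once the replacement succeeds, set `deletion_protection` back to `true` to protect the new rule.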

### Optional

- `applies_to_all_workspaces` (Boolean) When `true`, enables this rule for every workspace in the organization, including workspaces created later.
- `deletion_protection` (Boolean) Whether Terraform refuses to destroy or replace the federation rule. Destroying or replacing the rule archives it. Defaults to `true`. To destroy or replace the rule, set this to `false` and apply that change first.
- `description` (String) Optional free-text description.
- `token_lifetime_seconds` (Number) Lifetime in seconds for access tokens minted via this rule (60-86400). Defaults to 3600 (1h). Minted tokens are capped at `max(60, min(this value, 2 × remaining assertion validity))` seconds.
Removing it from the configuration keeps the current value.
- `workspace_id` (String) ID of the workspace to enable this rule in. Required unless `applies_to_all_workspaces` is `true`. Changing it disables the rule in the old workspace. Removing it leaves the rule's workspaces as they are. To add workspaces, use `anthropic_federation_rule_workspace`.
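
The `token_lifetime_seconds` cap means a short-lived assertion can yield a token that expires well before the configured lifetime. The sketch below evaluates the formula locally for illustration only; it does not affect the tokens a rule mints. The local and output names and the sample validity values are hypothetical.

```terraform
locals {
  # The default configured lifetime, in seconds.
  token_lifetime_seconds = 3600

  # Hypothetical remaining assertion validity at exchange time, in seconds.
  remaining_validity_samples = [10, 300, 7200]
}

# Hypothetical output mapping remaining validity to the resulting cap.
output "token_lifetime_cap" {
  value = {
    for r in local.remaining_validity_samples :
    tostring(r) => max(60, min(local.token_lifetime_seconds, 2 * r))
  }
}
```

With 10 seconds remaining, the 60-second floor applies. With 300 seconds remaining, the cap is 600 seconds. With 7200 seconds remaining, the configured 3600 seconds applies.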

### Read-Only

- `archived_at` (String) If set, this rule is archived and rejects token exchange.
- `archived_by_actor_id` (String) Tagged ID (`user_`/`svac_`) of the actor that archived this rule.
- `created_at` (String) When this rule was created.
- `created_by_actor_id` (String) Tagged ID (`user_`/`svac_`) of the actor that created this rule.
- `id` (String) Tagged ID of the federation rule.
- `issuer_name` (String) Issuer's display name at read time.
- `updated_at` (String) When this rule was last updated.
- `updated_by_actor_id` (String) Tagged ID (`user_`/`svac_`) of the actor that last updated this rule.
- `workspace_ids` (List of String) Tagged IDs of the workspaces this rule is enabled for. May be empty for older rules that only carry the legacy `workspace_id` binding. Ignored at exchange time when `applies_to_all_workspaces` is true (the list may still be non-empty).
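
Read-only attributes can be referenced like any other resource attribute. A minimal sketch, assuming the `example_federation_rule` resource from Example Usage is in the same module; the output names are hypothetical.

```terraform
# Hypothetical output names; requires the Example Usage resource.
output "federation_rule_id" {
  value = anthropic_federation_rule.example_federation_rule.id
}

# May be empty for legacy rules, and is ignored at exchange time
# when applies_to_all_workspaces is true.
output "federation_rule_workspace_ids" {
  value = anthropic_federation_rule.example_federation_rule.workspace_ids
}
```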

<a id="nestedatt--match"></a>
### Nested Schema for `match`

Optional:

- `audience` (String) Exact match against the `aud` claim (if `aud` is an array, any element may match). When omitted, the JWT's `aud` must still equal Anthropic's expected audience for the issuer; setting this field overrides that default.
- `claims` (Map of String) Exact-match `{claim: value}` pairs against top-level claims. Only string-valued claims can be matched; use `condition` for non-string claims.
- `condition` (String) CEL expression over claims, for logic the structural fields can't express. Must evaluate to a boolean and may reference only the `claims` variable; a constant-true expression (such as `true`) is rejected with HTTP 400.
- `subject_prefix` (String) Matches the verified JWT `sub` claim. Exact match unless the value ends with `*`, in which case it is a prefix match. Example: `repo:my-org/my-repo:ref:refs/heads/main`.
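
An "either this value or that one" test cannot be written with exact-match `claims`, which is where `condition` helps. The sketch below combines a prefix match, an exact claim match, and a CEL expression. It assumes that all configured fields must match together and that `claims` is exposed to CEL as a map with a string `ref` entry. The resource label, rule name, and tag prefix are hypothetical.

```terraform
# Hypothetical resource label and rule name.
resource "anthropic_federation_rule" "release_pipeline" {
  issuer_id    = "fdis_01SDCCSbTxrXDpWc1phhtcfK"
  name         = "release-pipeline"
  oauth_scope  = "workspace:developer"
  workspace_id = "wrkspc_01AbCdEfGhJkLmNpQrStUvWx"

  # Assumption: a JWT must satisfy all three fields.
  match = {
    # Trailing "*" makes this a prefix match on the sub claim.
    subject_prefix = "repo:my-org/my-repo:*"

    # Exact match on a string-valued top-level claim.
    claims = {
      repository_owner_id = "987654321"
    }

    # Accept the main branch or any tag starting with "v" (hypothetical prefix).
    # Assumption: claims.ref is available to CEL as a string.
    condition = "claims.ref == 'refs/heads/main' || claims.ref.startsWith('refs/tags/v')"
  }

  target = {
    service_account = { service_account_id = "svac_01SDCCSbTxrXDpWc1phhtcfK" }
  }
}
```

CEL accepts single-quoted string literals, which avoids escaping double quotes inside the Terraform string.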


<a id="nestedatt--target"></a>
### Nested Schema for `target`

Required:

- `service_account` (Attributes) Service account that tokens minted via this rule act as. (see [below for nested schema](#nestedatt--target--service_account))

<a id="nestedatt--target--service_account"></a>
### Nested Schema for `target.service_account`

Optional:

- `service_account_id` (String) Tagged ID of the service account to mint tokens for.

Read-Only:

- `service_account_name` (String) Service account's display name at read time. Ignored on writes.
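
The target is set by ID, and the display name is read back from the nested attribute. A minimal sketch follows; the variable, resource label, rule name, and output name are hypothetical, the `svac_` check is an optional local safeguard, and `startswith` needs Terraform v1.3 or later.

```terraform
# Hypothetical variable with an optional check on the tagged ID prefix.
variable "service_account_id" {
  type = string

  validation {
    condition     = startswith(var.service_account_id, "svac_")
    error_message = "Expected a tagged service account ID starting with svac_."
  }
}

# Hypothetical resource label and rule name.
resource "anthropic_federation_rule" "deploy" {
  issuer_id    = "fdis_01SDCCSbTxrXDpWc1phhtcfK"
  name         = "deploy"
  oauth_scope  = "workspace:developer"
  workspace_id = "wrkspc_01AbCdEfGhJkLmNpQrStUvWx"

  match = {
    subject_prefix = "repo:my-org/my-repo:ref:refs/heads/main"
  }

  target = {
    service_account = { service_account_id = var.service_account_id }
  }
}

# Display name as of the last read.
output "deploy_service_account_name" {
  value = anthropic_federation_rule.deploy.target.service_account.service_account_name
}
```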

## Import

An existing rule can be imported by ID with the [`terraform import` command](https://developer.hashicorp.com/terraform/cli/commands/import), for example:

```shell
terraform import anthropic_federation_rule.example_federation_rule '<federation_rule_id>'
```
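
In Terraform v1.5.0 and later, the same import can be declared in configuration so that it shows up in `terraform plan` first. A minimal sketch, assuming the `example_federation_rule` resource block from Example Usage is in the root module and that the ID format matches the command above:

```terraform
# Assumption: the matching resource block is defined in the root module.
import {
  to = anthropic_federation_rule.example_federation_rule

  # Replace the placeholder with the rule's tagged ID.
  id = "<federation_rule_id>"
}
```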
