---
# generated by https://github.com/hashicorp/terraform-plugin-docs
page_title: "anthropic_federation_rule_workspace Resource - Anthropic"
subcategory: ""
description: |-
  Enables a federation rule for a workspace.
---

# anthropic_federation_rule_workspace (Resource)

Enables a federation rule for a workspace.

## Example Usage

```terraform
resource "anthropic_federation_rule_workspace" "example_federation_rule_workspace" {
  federation_rule_id = anthropic_federation_rule.example_federation_rule.id
  workspace_id       = "wrkspc_01AbCdEfGhJkLmNpQrStUvWx"
}
```

<!-- schema generated by tfplugindocs -->
## Schema

### Required

- `federation_rule_id` (String) ID of the federation rule. Cannot be updated in place: changing it replaces (destroys and re-creates) the resource.
- `workspace_id` (String) Tagged ID of the workspace to enable this rule for. Cannot be updated in place: changing it replaces (destroys and re-creates) the resource.
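
Because each resource pairs one rule with one workspace, and neither argument can be updated in place, enabling a rule for several workspaces takes one resource instance per workspace. A minimal sketch using `for_each`, assuming the provider is already configured; the variable names and the resource label `enabled` are hypothetical:

```terraform
# Hypothetical input: ID of an existing federation rule.
variable "federation_rule_id" {
  type = string
}

# Hypothetical input: tagged IDs of the workspaces to enable the rule for.
variable "workspace_ids" {
  type = set(string)
}

# One instance per workspace, addressed by its workspace ID.
resource "anthropic_federation_rule_workspace" "enabled" {
  for_each = var.workspace_ids

  # Shared by all instances, so changing it replaces every one of them.
  federation_rule_id = var.federation_rule_id
  workspace_id       = each.value
}
```

Keying instances by workspace ID means that adding or removing an ID creates or destroys only that instance. With `count` over a list, removing an early element would shift the later indices and replace those instances too.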

### Read-Only

- `created_at` (String) When this workspace was enabled for the rule.
- `created_by_actor_id` (String) Tagged ID (`user_...` or `svac_...`) of the actor that enabled this workspace for the rule, if known.
- `id` (String) Tagged ID of the workspace this rule is enabled for.
- `workspace_name` (String) Display name of the workspace. Populated in list responses; null in the response to the enable request.
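
Since `workspace_name` can be null and `created_by_actor_id` is set only if known, expressions that read them may need a fallback. A minimal sketch against the resource from Example Usage, where `created_by_actor_id` can be null; the output names and the `"unknown"` placeholder are hypothetical:

```terraform
# Hypothetical output: the display name if present, otherwise the workspace ID.
output "workspace_label" {
  value = coalesce(
    anthropic_federation_rule_workspace.example_federation_rule_workspace.workspace_name,
    anthropic_federation_rule_workspace.example_federation_rule_workspace.workspace_id,
  )
}

# Hypothetical output: the actor ID if known, otherwise "unknown".
output "enabled_by" {
  value = coalesce(
    anthropic_federation_rule_workspace.example_federation_rule_workspace.created_by_actor_id,
    "unknown",
  )
}
```

`coalesce` returns its first argument that is neither null nor an empty string, so a null value falls through to the fallback.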

## Import

Import is supported with the [`terraform import` command](https://developer.hashicorp.com/terraform/cli/commands/import). The import ID is the federation rule ID and the workspace ID joined by a slash, for example:

```shell
terraform import anthropic_federation_rule_workspace.example_federation_rule_workspace '<federation_rule_id>/<workspace_id>'
```
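
In Terraform v1.5.0 and later, the same import can be declared in configuration with an `import` block. A minimal sketch, assuming the block accepts the same ID format as the command above; replace the placeholders with real IDs:

```terraform
# Assumption: the ID format matches the one used by `terraform import`.
import {
  to = anthropic_federation_rule_workspace.example_federation_rule_workspace
  id = "<federation_rule_id>/<workspace_id>"
}

# The arguments should match the two halves of the import ID.
resource "anthropic_federation_rule_workspace" "example_federation_rule_workspace" {
  federation_rule_id = "<federation_rule_id>"
  workspace_id       = "<workspace_id>"
}
```

Run `terraform plan` to preview the import before applying it. Because neither argument can be updated in place, a value that differs from the imported one would plan a replacement.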
