---
# generated by https://github.com/hashicorp/terraform-plugin-docs
page_title: "anthropic_rbac_group Resource - Anthropic"
subcategory: ""
description: |-
  
---

# anthropic_rbac_group (Resource)

Manages an RBAC (role-based access control) Group.

## Example Usage

```terraform
resource "anthropic_rbac_group" "example_rbac_group" {
  name = "Engineering"
}
```

<!-- schema generated by tfplugindocs -->
## Schema

### Required

- `name` (String) Name of the RBAC Group. Uniqueness is not enforced, so more than one group can have the same name.
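
Because names are not unique, `id` is the safer value to pass to other configuration. The following is a minimal sketch, assuming the provider is already configured. The resource label `engineering`, the keys `platform` and `product`, and the output name are hypothetical.

```terraform
# Hypothetical: two groups that share one display name.
resource "anthropic_rbac_group" "engineering" {
  # Placeholder keys; they only distinguish the instances inside Terraform.
  for_each = toset(["platform", "product"])

  name = "Engineering"
}

# Hypothetical output mapping each key to the ID of its group.
output "engineering_group_ids" {
  value = { for key, group in anthropic_rbac_group.engineering : key => group.id }
}
```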

### Optional

- `deletion_protection` (Boolean) Whether Terraform refuses to destroy or replace the RBAC Group (both operations delete it). Defaults to `true`. To destroy or replace the group, first set this to `false` and apply that change.
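
Removing a protected group therefore takes two separate runs. The following is a minimal sketch of the first run, assuming the provider is already configured and reusing the resource from the Example Usage section.

```terraform
# Assumes the provider is configured and this group already exists in state.
resource "anthropic_rbac_group" "example_rbac_group" {
  name = "Engineering"

  # Run 1: turn protection off and apply this change on its own.
  deletion_protection = false
}

# Run 2: once run 1 has been applied, delete the resource block above and
# apply again to destroy the group.
```

The order matters: deleting the block in the first run would ask Terraform to destroy the group while protection is still enabled.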

### Read-Only

- `created_at` (String) RFC 3339 timestamp of when the RBAC Group was created.
- `id` (String) ID of the RBAC Group.
- `role_ids` (List of String) IDs of the RBAC Roles attached to this RBAC Group. Role attachment is managed in the admin settings and is read-only in this API. A `null` value means role data was temporarily unavailable, which is different from an empty list (no roles attached); retry to get the actual value.
- `source_type` (String) How the RBAC Group was created: `"direct"` for groups created directly (for example, in the organization's admin settings), or `"scim"` for groups provisioned by the identity provider. Available values: `"direct"`, `"scim"`.
- `updated_at` (String) RFC 3339 timestamp of when the RBAC Group was last updated.
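
Read-only attributes can be referenced like any other resource attribute, but `role_ids` needs a `null` check before it is passed to functions such as `length`. The following is a minimal sketch, assuming the provider is already configured; the output names are hypothetical.

```terraform
# Assumes the provider is configured.
resource "anthropic_rbac_group" "example_rbac_group" {
  name = "Engineering"
}

# Hypothetical output: false when role data was temporarily unavailable.
output "role_data_available" {
  value = anthropic_rbac_group.example_rbac_group.role_ids != null
}

# Hypothetical output: the number of attached roles, or null when role data
# was unavailable, so that "unknown" is not reported as zero roles.
output "role_count" {
  value = (
    anthropic_rbac_group.example_rbac_group.role_ids == null
    ? null
    : length(anthropic_rbac_group.example_rbac_group.role_ids)
  )
}

# Hypothetical output: true when the identity provider provisioned the group.
output "is_scim_provisioned" {
  value = anthropic_rbac_group.example_rbac_group.source_type == "scim"
}
```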

## Import

An existing RBAC Group can be imported by its ID with the [`terraform import` command](https://developer.hashicorp.com/terraform/cli/commands/import), for example:

```shell
terraform import anthropic_rbac_group.example_rbac_group '<rbac_group_id>'
```
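
Terraform 1.5 and later can also declare an import in configuration with an `import` block. The following is a minimal sketch, assuming the block accepts the same ID as the `terraform import` command and that the existing group is named `Engineering`. Replace `<rbac_group_id>` with the actual ID.

```terraform
# Requires Terraform 1.5 or later. Assumes the same ID format as the CLI import.
import {
  to = anthropic_rbac_group.example_rbac_group
  id = "<rbac_group_id>" # Placeholder: replace with the existing group's ID.
}

resource "anthropic_rbac_group" "example_rbac_group" {
  # Assumed name; it should match the existing group so the plan shows no name change.
  name = "Engineering"
}
```

With this form, `terraform plan` previews the import and `terraform apply` performs it.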
