---
# generated by https://github.com/hashicorp/terraform-plugin-docs
page_title: "anthropic_rbac_group_member Resource - Anthropic"
subcategory: ""
description: |-
  Manages a User's membership in an RBAC Group.
---

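# anthropic_rbac_group_member (Resource)

Manages a User's membership in an RBAC Group. Each resource instance links one User to one RBAC Group.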

## Example Usage

```terraform
resource "anthropic_rbac_group_member" "example_rbac_group_member" {
  rbac_group_id = anthropic_rbac_group.example_rbac_group.id
  user_id       = "user_01WxYzAbCdEfGhJkMnPqRsTu"
}
```

<!-- schema generated by tfplugindocs -->
## Schema

### Required

- `rbac_group_id` (String) ID of the RBAC Group the User belongs to.
  Cannot be updated in place: changing it replaces (destroys and re-creates) the resource.
- `user_id` (String) ID of the User who is a member of the RBAC Group.
  Cannot be updated in place: changing it replaces (destroys and re-creates) the resource.
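
Because changing either argument replaces the resource, the way instances are keyed matters when one group has several members. A minimal sketch using `for_each`, assuming the group ID and User IDs are passed in as input variables; the names `rbac_group_id` (the variable), `member_user_ids`, and `members` are hypothetical:

```terraform
# Hypothetical input: ID of an existing RBAC Group.
variable "rbac_group_id" {
  type = string
}

# Hypothetical input: IDs of the Users to add to that group.
variable "member_user_ids" {
  type = set(string)
}

# "members" is an illustrative name. One instance per User, keyed by User ID.
resource "anthropic_rbac_group_member" "members" {
  for_each = var.member_user_ids

  rbac_group_id = var.rbac_group_id
  user_id       = each.value
}
```

With instances keyed by User ID, removing one ID from the set destroys only that membership. With `count` over a list, removing an entry from the middle shifts the later indexes, which changes `user_id` on those instances and forces their replacement.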

### Read-Only

- `created_at` (String) RFC 3339 timestamp of when the User was added to the RBAC Group.
- `email` (String) Email of the User.
- `id` (String) ID of the User.
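
Read-only attributes cannot be set in configuration, but they can be referenced once the resource exists. A minimal sketch that exposes two of them as outputs, assuming the `example_rbac_group_member` resource from Example Usage is in the same module; the output names are hypothetical:

```terraform
# Hypothetical output name. RFC 3339 timestamp of when the User joined the group.
output "member_added_at" {
  value = anthropic_rbac_group_member.example_rbac_group_member.created_at
}

# Hypothetical output name. Marked sensitive (an optional choice) so the
# address is redacted in plan and apply output.
output "member_email" {
  value     = anthropic_rbac_group_member.example_rbac_group_member.email
  sensitive = true
}
```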

## Import

Import an existing membership with the [`terraform import` command](https://developer.hashicorp.com/terraform/cli/commands/import). The import ID is the RBAC Group ID and the User ID joined by a slash, for example:

```shell
terraform import anthropic_rbac_group_member.example_rbac_group_member '<rbac_group_id>/<user_id>'
```
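
In Terraform v1.5.0 and later, an import can also be declared in configuration with an `import` block. A minimal sketch, assuming this resource accepts the same `<rbac_group_id>/<user_id>` ID through an `import` block as it does on the command line; the angle-bracket values are placeholders to replace with real IDs:

```terraform
# Assumption: the ID format matches the one used by `terraform import`.
import {
  to = anthropic_rbac_group_member.example_rbac_group_member
  id = "<rbac_group_id>/<user_id>"
}

# Use the same IDs as in the import ID; a different value for either
# argument would cause Terraform to plan a replacement.
resource "anthropic_rbac_group_member" "example_rbac_group_member" {
  rbac_group_id = "<rbac_group_id>"
  user_id       = "<user_id>"
}
```

Unlike the CLI command, an `import` block lets you review the import with `terraform plan` before `terraform apply` writes it to state.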
