---
# generated by https://github.com/hashicorp/terraform-plugin-docs
page_title: "anthropic_service_account Resource - Anthropic"
subcategory: ""
description: |-
  Named non-human identity within the caller's organization.
  A service account is a pure identity: a name plus an organization. Authorization
  is defined on whatever references it (federation rules).
---

# anthropic_service_account (Resource)

Named non-human identity within the caller's organization.

A service account is a pure identity: a name plus an organization. Authorization
is defined on whatever references it (federation rules).

## Example Usage

```terraform
resource "anthropic_service_account" "example_service_account" {
  name = "ci-deploy-bot"
}
```

<!-- schema generated by tfplugindocs -->
## Schema

### Required

- `name` (String) Slug identifier (lowercase letters, digits, and hyphens). Must be unique within the organization; a duplicate name returns HTTP 409 (Conflict).
Cannot be updated in place: changing it replaces (destroys and re-creates) the resource.
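
A minimal sketch of catching a malformed slug before any API call, using a Terraform variable `validation` block. It assumes the provider is already configured. The variable name `service_account_name` and the resource label `validated` are hypothetical, and the regular expression encodes only the character set listed above.

```terraform
# Hypothetical input variable that supplies the service account name.
variable "service_account_name" {
  type        = string
  description = "Slug for the service account."
  default     = "ci-deploy-bot"

  validation {
    # Checks the documented character set: lowercase, digits, hyphens.
    condition     = can(regex("^[a-z0-9-]+$", var.service_account_name))
    error_message = "The name must contain only lowercase letters, digits, and hyphens."
  }
}

# Hypothetical resource label.
resource "anthropic_service_account" "validated" {
  # Changing this value replaces the resource.
  name = var.service_account_name
}
```

This check covers the format only. Uniqueness depends on what already exists in the organization, so a duplicate name still surfaces as a 409 from the API.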

### Optional

- `deletion_protection` (Boolean) Whether Terraform refuses to destroy or replace the service account (either operation archives it). Defaults to `true`. To destroy or replace it, first set this to `false` and apply that change.
- `description` (String) Optional free-text description.
- `organization_role` (String) Organization-level role. Defaults to `developer`.
Available values: `admin`, `developer`.
Removing this argument from the configuration keeps the current value rather than resetting it to the default.
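
A minimal sketch of the optional arguments, set up for the first of the two applies needed to destroy or replace a protected service account. It assumes the provider is already configured; the `description` text and the replacement name mentioned in the comments are hypothetical.

```terraform
resource "anthropic_service_account" "example_service_account" {
  # Step 2 (a later, separate apply): change the name, for example to the
  # hypothetical "ci-deploy-bot-v2", or remove this resource block entirely.
  name = "ci-deploy-bot"

  # Hypothetical free-text description.
  description = "Identity used by the CI deployment pipeline."

  # Set explicitly: deleting this line later keeps whatever role is current.
  organization_role = "developer"

  # Step 1: set to false and apply while leaving `name` unchanged.
  deletion_protection = false
}
```

To move an account from `admin` back to `developer`, set `organization_role = "developer"` explicitly instead of deleting the argument.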

### Read-Only

- `archived_at` (String) When this service account was archived. Set only if the service account is archived.
- `archived_by_actor_id` (String) Tagged ID (`user_`/`svac_`) of the actor that archived this service account.
- `created_at` (String) When this service account was created.
- `created_by_actor_id` (String) Tagged ID (`user_`/`svac_`) of the actor that created this service account.
- `id` (String) Tagged ID of the service account.
- `updated_at` (String) When this service account was last updated.
- `updated_by_actor_id` (String) Tagged ID (`user_`/`svac_`) of the actor that last updated this service account.
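
Read-only attributes can be referenced like any other resource attribute. The sketch below exposes a few of them as outputs, for instance so that another configuration can refer to this identity by its `id`. The output names are hypothetical.

```terraform
resource "anthropic_service_account" "example_service_account" {
  name = "ci-deploy-bot"
}

# Hypothetical output: the tagged ID of the service account.
output "service_account_id" {
  value = anthropic_service_account.example_service_account.id
}

# Hypothetical output: tagged ID (user_/svac_) of the creating actor.
output "service_account_created_by" {
  value = anthropic_service_account.example_service_account.created_by_actor_id
}

# Hypothetical output: if set, this service account is archived.
output "service_account_archived_at" {
  value = anthropic_service_account.example_service_account.archived_at
}
```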

## Import

Import is supported using the [`terraform import` command](https://developer.hashicorp.com/terraform/cli/commands/import), for example:

```shell
terraform import anthropic_service_account.example_service_account '<service_account_id>'
```
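
On Terraform 1.5 or later, the same import can likely be written declaratively with an `import` block. This is a sketch that assumes the block accepts the same ID as the command above; `<service_account_id>` is a placeholder, and the `name` value is assumed to match the existing account.

```terraform
import {
  # Address of the resource block that will manage the imported account.
  to = anthropic_service_account.example_service_account

  # Placeholder. Assumption: same ID format as the `terraform import` command.
  id = "<service_account_id>"
}

resource "anthropic_service_account" "example_service_account" {
  # Assumption: matches the existing account's name.
  name = "ci-deploy-bot"
}
```

Review the plan before applying: because `name` cannot be updated in place, a mismatched name would call for replacing the account.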
