---
# generated by https://github.com/hashicorp/terraform-plugin-docs
page_title: "anthropic_skill Resource - Anthropic"
subcategory: ""
description: |-
  A Claude skill: a directory of files with a SKILL.md at its root. Changing a file publishes a new version. Changing the name in SKILL.md, together with the top-level directory that must match it, replaces the skill. Destroying or replacing the skill deletes every published version. If someone publishes a version outside Terraform, the next apply publishes your files again.
---

# anthropic_skill (Resource)

A Claude skill: a directory of files with a `SKILL.md` at its root. Changing a file publishes a new version. Changing the `name` in `SKILL.md`, together with the top-level directory that must match it, replaces the skill. Destroying or replacing the skill deletes every published version. If someone publishes a version outside Terraform, the next apply publishes your files again.
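
Because the `name` and the directory change together, one option is to derive both from a single local value. This is a minimal sketch; the local `skill_name`, the resource label `release_notes`, and the skill's text are hypothetical.

```terraform
locals {
  # Hypothetical name, used for both the directory and the `name` in SKILL.md.
  # Editing this value changes both, which replaces the skill.
  skill_name = "release-notes"
}

# Hypothetical resource label and skill text.
resource "anthropic_skill" "release_notes" {
  file {
    path = "${local.skill_name}/SKILL.md"

    # Editing the text below, but not the name, publishes a new version.
    content = <<-EOT
      ---
      name: ${local.skill_name}
      description: Draft release notes from a list of merged changes.
      ---

      Group changes by area and lead with breaking changes.
    EOT
  }
}
```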

## Example Usage

```terraform
resource "anthropic_skill" "example_skill" {
  display_name = "House SQL style"

  # Put all files in one top-level directory, with SKILL.md at its root.
  file {
    path    = "sql-style/SKILL.md"
    content = <<-EOT
      ---
      name: sql-style
      description: Write SQL that follows the team's house style.
      ---

      Lowercase keywords, one clause per line, CTEs over nested subqueries.
    EOT
  }

  file {
    path    = "sql-style/conventions.md"
    content = "- lowercase keywords\n- one clause per line\n- prefer CTEs\n"
  }
}

# Publishes every file under runbooks/. The directory's name must match the
# `name` in runbooks/SKILL.md.
resource "anthropic_skill" "from_directory" {
  dynamic "file" {
    for_each = fileset(path.module, "runbooks/**")
    content {
      path   = file.value
      source = "${path.module}/${file.value}"
    }
  }
}
```

<!-- schema generated by tfplugindocs -->
## Schema

### Optional

- `deletion_protection` (Boolean) Whether Terraform refuses to destroy or replace the skill, since either action deletes it. Defaults to `true`. To destroy or replace the skill, set this to `false` and apply that change first.
- `display_name` (String) Single-line label for the skill, at most 255 characters. Defaults to the `name` in `SKILL.md`. Changing it replaces the skill, which deletes every published version.
- `file` (Block Set) A file in the skill. Put all files in one top-level directory, with `SKILL.md` at its root. Declare every file, because a new version contains only the files declared here. (see [below for nested schema](#nestedblock--file))
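
Lifting `deletion_protection` takes its own apply before the destroy or replacement. One way to sketch this, assuming a hypothetical `protect_skill` variable and a hypothetical `scratch` skill:

```terraform
# Hypothetical variable that toggles protection without editing the resource.
variable "protect_skill" {
  type    = bool
  default = true
}

# Hypothetical skill used only for illustration.
resource "anthropic_skill" "scratch" {
  # Apply `false` on its own first; only then destroy or replace the skill.
  deletion_protection = var.protect_skill

  file {
    path    = "scratch/SKILL.md"
    content = <<-EOT
      ---
      name: scratch
      description: A temporary skill for experiments.
      ---

      Answer briefly.
    EOT
  }
}
```

Run `terraform apply -var="protect_skill=false"` with no other changes to the skill. Then make the replacing change, such as setting a new `display_name`, and apply again with the same variable.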

### Read-Only

- `created_at` (String) When the skill was created.
- `id` (String) Unique identifier for the skill.
- `latest_version_id` (String) ID of the skill's newest version.
- `source` (String) Where the skill comes from: `custom` for a skill that Terraform manages.
- `source_sha256` (Map of String) The SHA-256, as lowercase hex, of each file whose `file` block sets `source`, keyed by the file's `path`.
- `type` (String) Object type.
- `updated_at` (String) When the skill's latest version was last updated.
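
These attributes can be exposed as outputs. The sketch below assumes the `from_directory` resource from Example Usage; the output names are hypothetical.

```terraform
# Hypothetical output: the ID of the newest published version.
output "runbooks_version_id" {
  value = anthropic_skill.from_directory.latest_version_id
}

# Hypothetical output: the map key is the file's `path` in the skill, not its
# location on disk.
output "runbooks_skill_md_sha256" {
  value = anthropic_skill.from_directory.source_sha256["runbooks/SKILL.md"]
}
```

The map covers only files set with `source`, so a file set with `content` has no key to look up.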

<a id="nestedblock--file"></a>
### Nested Schema for `file`

Required:

- `path` (String) Path of the file in the skill, such as `"my-skill/SKILL.md"`.

Optional:

- `content` (String) The file's content as UTF-8 text. Set exactly one of `content` and `source`.
- `source` (String) Path of a file on disk to upload, such as `"${path.module}/files/template.xlsx"`. Use it for binary or large files. State stores only the file's SHA-256. Set exactly one of `content` and `source`.
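
The choice between `content` and `source` is made per `file` block, so one skill can use both. A minimal sketch, assuming a hypothetical `report` skill and that `files/SKILL.md` and `files/template.xlsx` exist in the module directory:

```terraform
# Hypothetical skill; its SKILL.md is assumed to declare `name: report`.
resource "anthropic_skill" "report" {
  # UTF-8 text: file() reads it into a string for `content`.
  file {
    path    = "report/SKILL.md"
    content = file("${path.module}/files/SKILL.md")
  }

  # Binary data: `source` uploads it, and state keeps only its SHA-256.
  file {
    path   = "report/template.xlsx"
    source = "${path.module}/files/template.xlsx"
  }
}
```

Terraform's `file()` function accepts only valid UTF-8 text, so the spreadsheet goes through `source` instead.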

## Import

Import an existing skill by its ID with the [`terraform import` command](https://developer.hashicorp.com/terraform/cli/commands/import), for example:

```shell
terraform import anthropic_skill.example_skill '<skill_id>'
```
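
In Terraform v1.5.0 and later, the same import can be written as an `import` block, which shows up in the plan before anything changes. This sketch assumes the block takes the same skill ID as the command and targets the `example_skill` resource from Example Usage.

```terraform
import {
  # The resource address that will manage the existing skill.
  to = anthropic_skill.example_skill

  # Assumption: the same ID that `terraform import` accepts. Replace the placeholder.
  id = "<skill_id>"
}
```

Declare every file of the existing skill in the resource before applying, because any new version contains only the declared files.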
