---
# generated by https://github.com/hashicorp/terraform-plugin-docs
page_title: "anthropic_telemetry_destination Resource - Anthropic"
subcategory: ""
description: |-
  An OpenTelemetry destination: an OTLP/HTTP endpoint, the request headers sent with every delivery to it, what the exported spans contain, and which workspaces it covers. A destination belongs to an organization. A workspace's spans go to every enabled destination that covers it.
  Write-only arguments are never stored in Terraform state or shown in plan output, and setting one needs Terraform 1.11 or later. Terraform cannot see when a write-only value changes, so to send a new value, also change the argument's _wo_version companion.
---

# anthropic_telemetry_destination (Resource)

An OpenTelemetry destination: an OTLP/HTTP endpoint, the request headers sent with every delivery to it, what the exported spans contain, and which workspaces it covers. A destination belongs to an organization. A workspace's spans go to every enabled destination that covers it.

Write-only arguments are never stored in Terraform state or shown in plan output, and setting one needs Terraform 1.11 or later. Terraform cannot see when a write-only value changes, so to send a new value, also change the argument's `_wo_version` companion.

## Example Usage

```terraform
resource "anthropic_telemetry_destination" "example_telemetry_destination" {
  endpoint_url = "https://gateway.example.com"
  workspaces   = { all = {} }
}
```

<!-- schema generated by tfplugindocs -->
## Schema

### Required

- `endpoint_url` (String) The base URL of your collector's OTLP/HTTP endpoint, for example `https://gateway.example.com`.

The URL must use `https` and a hostname, not an IP address. The port, if given, must be 443. The URL must not contain a query string, a fragment, or a username and password. At most 2,048 characters.

A path prefix, such as `/otlp`, is allowed. Don't include the per-signal path (`/v1/traces`), because the API appends it on delivery. If your collector takes traces on another path, also set `traces.endpoint_url`.
- `workspaces` (Attributes) Which of the organization's workspaces the destination covers.

`all` covers every current and future workspace. `exclude` does the same but skips the ones you list. `include` covers only the ones you list. On Claude Platform on AWS, `all` and `exclude` apply to every Region.

A workspace added to or removed from the list outside Terraform shows in the plan, and the apply undoes that change, which can start or stop that workspace's export. If the list is managed outside Terraform, set `lifecycle { ignore_changes = [workspaces] }`. A configuration can list at most 100 workspaces; to cover more, use `all`, or `exclude` with the workspaces to leave out.

On Claude Platform on AWS, Terraform needs the `ListAccountTelemetryDestinationWorkspaces` action to read the list; without it, Terraform warns and does not see changes to the list. Terraform sees only the workspaces of your account and Region. An apply that replaces the destination or switches between `all`, `include`, and `exclude` can remove the workspaces that Terraform cannot see from the list, and the plan does not show that removal. (see [below for nested schema](#nestedatt--workspaces))
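
The following minimal sketch combines an `endpoint_url` that has a path prefix with a workspace list managed outside Terraform. It assumes the provider is already configured; the resource name `externally_managed` is a placeholder.

```terraform
# "externally_managed" is a hypothetical resource name.
resource "anthropic_telemetry_destination" "externally_managed" {
  # Path prefix only; the API appends /v1/traces on delivery.
  endpoint_url = "https://gateway.example.com/otlp"

  # Created with no IDs, so it covers no workspace until some are added elsewhere.
  workspaces = { include = {} }

  lifecycle {
    # Keep an apply from undoing list changes made outside Terraform.
    ignore_changes = [workspaces]
  }
}
```

With this `endpoint_url`, traces go to `https://gateway.example.com/otlp/v1/traces`.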

### Optional

> **NOTE**: [Write-only arguments](https://developer.hashicorp.com/terraform/language/resources/ephemeral#write-only-arguments) are supported in Terraform 1.11 and later.

- `display_name` (String) Human-readable name for the destination, 1 to 255 characters.
- `headers_wo` (Map of String, Sensitive, [Write-only](https://developer.hashicorp.com/terraform/language/resources/ephemeral#write-only-arguments)) Request headers that the API sends with every delivery, typically your collector's authentication header (for example `authorization`).

The API never returns the values. Reads show only `header_names`.

At most 20 headers. Names are at most 128 characters. Two names can't differ only in case. Values are printable ASCII, at most 4,096 characters, and can't begin or end with a space. Names and values together are at most 16,384 bytes.

Reserved names are rejected, for example `host`, `cookie`, `user-agent`, and names that start with `content-`, `proxy-`, `x-forwarded-`, or `anthropic-`. For this check, `_` in a name counts as `-`.

Terraform doesn't store the header values. To add, change, or remove a header, change the configuration and also change `headers_wo_version`: the provider then sends every configured header and removes any header that is not in the configuration.

If you change the scheme, host, or port of `endpoint_url`, change `headers_wo_version` in the same apply, or replace the resource (`terraform apply -replace`). If you do not, the API removes all headers from the destination, `header_names` reads back empty, and the provider does not send the headers again until you change `headers_wo_version`.
- `headers_wo_version` (Number) Terraform never stores `headers_wo`, so it cannot tell when the value changes. Set this to any number and change it whenever `headers_wo` changes: a change sends the configured `headers_wo` to the API in place. The version number itself is not sent to the API.
- `traces` (Attributes) The settings for the traces that the destination receives. If you leave it out, every setting takes its default. (see [below for nested schema](#nestedatt--traces))
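
One way to pair `headers_wo` with `headers_wo_version` is sketched here. It assumes the provider is already configured and that the collector accepts a bearer token; the variable `collector_token`, the resource name `with_headers`, and the display name are placeholders.

```terraform
terraform {
  # Write-only arguments need Terraform 1.11 or later.
  required_version = ">= 1.11"
}

# Hypothetical variable. Ephemeral values are kept out of state and plan files.
variable "collector_token" {
  type      = string
  sensitive = true
  ephemeral = true
}

# "with_headers" is a hypothetical resource name.
resource "anthropic_telemetry_destination" "with_headers" {
  display_name = "Example collector" # placeholder
  endpoint_url = "https://gateway.example.com"
  workspaces   = { all = {} }

  headers_wo = {
    # Assumption: the collector expects a bearer token.
    authorization = "Bearer ${var.collector_token}"
  }

  # Change this whenever headers_wo changes, or whenever the scheme, host,
  # or port of endpoint_url changes.
  headers_wo_version = 1
}
```

To rotate the token, supply the new value and set `headers_wo_version = 2` in the same apply.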

### Read-Only

- `created_at` (String) Time the destination was created.
- `delivery_health` (Attributes) The most recent delivery results for this destination. (see [below for nested schema](#nestedatt--delivery_health))
- `header_names` (List of String) Names of the registered request headers. Header values are write-only and are never returned.
- `id` (String) The unique ID of the destination (`tdst_...`).
- `state` (Attributes) Whether the destination receives deliveries.

Terraform does not change `state`. To enable a destination again after the API disables it, use the Console or the API. `terraform apply -replace` also produces an enabled destination, but it deletes the old one first, so export stops if the API refuses the new one. (see [below for nested schema](#nestedatt--state))
- `updated_at` (String) Time of the last change to the destination's configuration or state. Changes to `delivery_health` don't change it.

An update that sets a header value always changes `updated_at`, even when the value is the same as before. Adding or removing a single workspace on the destination's list doesn't change `updated_at`, but an update to the destination that changes the list does.
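
Because Terraform does not change `state`, a `check` block (Terraform 1.5 or later) is one way to notice a disabled destination. A destination's state is either enabled or disabled, so this sketch tests whether `state.enabled` is set; the names `monitored` and `destination_enabled` are placeholders.

```terraform
# "monitored" is a hypothetical resource name.
resource "anthropic_telemetry_destination" "monitored" {
  endpoint_url = "https://gateway.example.com"
  workspaces   = { all = {} }
}

# "destination_enabled" is a hypothetical check name.
check "destination_enabled" {
  assert {
    # The state is either enabled or disabled.
    condition     = anthropic_telemetry_destination.monitored.state.enabled != null
    error_message = "The destination is disabled. Enable it in the Console or through the API."
  }
}
```

A failed `check` assertion produces a warning and does not stop the plan or apply.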

<a id="nestedatt--workspaces"></a>
### Nested Schema for `workspaces`

Optional:

- `all` (Attributes) (see [below for nested schema](#nestedatt--workspaces--all))
- `exclude` (Attributes) (see [below for nested schema](#nestedatt--workspaces--exclude))
- `include` (Attributes) (see [below for nested schema](#nestedatt--workspaces--include))

<a id="nestedatt--workspaces--all"></a>
### Nested Schema for `workspaces.all`


<a id="nestedatt--workspaces--exclude"></a>
### Nested Schema for `workspaces.exclude`

Optional:

- `workspace_ids` (Set of String) The IDs of the workspaces on the destination's list (`wrkspc_...`), at most 100. Without IDs, `include` covers no workspace and `exclude` covers all of them. The order of the IDs does not matter. An archived workspace can't be added. One already on the list can stay, but replacing the destination fails until you remove that workspace from the configuration.
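
As a minimal sketch, this destination covers every current and future workspace except the listed ones. It assumes the provider is already configured; the variable `excluded_workspace_ids` and the resource name `all_but_some` are placeholders.

```terraform
# Hypothetical variable that holds the workspace IDs to skip.
variable "excluded_workspace_ids" {
  type = set(string)
}

# "all_but_some" is a hypothetical resource name.
resource "anthropic_telemetry_destination" "all_but_some" {
  endpoint_url = "https://gateway.example.com"

  workspaces = {
    # An empty set makes the destination cover every workspace.
    exclude = { workspace_ids = var.excluded_workspace_ids }
  }
}
```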


<a id="nestedatt--workspaces--include"></a>
### Nested Schema for `workspaces.include`

Optional:

- `workspace_ids` (Set of String) The IDs of the workspaces on the destination's list (`wrkspc_...`), at most 100. Without IDs, `include` covers no workspace and `exclude` covers all of them. The order of the IDs does not matter. An archived workspace can't be added. One already on the list can stay, but replacing the destination fails until you remove that workspace from the configuration.
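
As a minimal sketch, this destination covers only the listed workspaces and checks the 100-ID limit at plan time. It assumes the provider is already configured; the variable `included_workspace_ids` and the resource name `selected` are placeholders.

```terraform
# Hypothetical variable that holds the workspace IDs to cover.
variable "included_workspace_ids" {
  type = set(string)

  validation {
    # A configuration can list at most 100 workspaces.
    condition     = length(var.included_workspace_ids) <= 100
    error_message = "List at most 100 workspaces, or use all or exclude instead."
  }
}

# "selected" is a hypothetical resource name.
resource "anthropic_telemetry_destination" "selected" {
  endpoint_url = "https://gateway.example.com"

  workspaces = {
    # An empty set makes the destination cover no workspace.
    include = { workspace_ids = var.included_workspace_ids }
  }
}
```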



<a id="nestedatt--traces"></a>
### Nested Schema for `traces`

Optional:

- `content_mode` (String) What the exported spans contain. Defaults to `metadata_only` on create.

On update, `null` sets `metadata_only`.

In Terraform, if you remove `content_mode` from the configuration, the destination keeps its current value, so a destination set to `content` keeps exporting content. To go back, set `content_mode = "metadata_only"` explicitly.

Compared with `metadata_only`, `content` adds model prompts, responses, and tool inputs and outputs.

Available values: `metadata_only`, `content`.
- `enabled` (Boolean) Whether the destination receives traces. Defaults to `true` on create. It cannot be `null`.

In Terraform, if you remove `enabled` from the configuration, the destination keeps its current value. To turn traces back on, set `enabled = true` explicitly.
- `endpoint_url` (String) The full URL of your collector's traces endpoint, for a collector that takes traces on a path other than `/v1/traces`. The API posts traces to it exactly as given and appends nothing.

The same rules as for the destination's `endpoint_url` apply, except that any path is allowed. It must have the same scheme, host, and port as the destination's `endpoint_url`. At most 2,048 characters.

On create, `null` is the same as leaving it out. On update, `null` removes it. The API then posts traces to the destination's `endpoint_url` with `/v1/traces` appended. A change of this URL alone keeps the registered headers.
- `max_content_bytes` (Number) The maximum number of bytes of content that one exported span can contain, from 1 up to the API's maximum. `null` sets no bound, so only the API's maximum applies.

On create, leaving it out is the same as `null`. The error for a value above the maximum states the maximum.
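
A minimal sketch that sets all four `traces` arguments follows. It assumes the provider is already configured; the resource name `custom_traces`, the path `/ingest/spans`, and the 4,096-byte bound are placeholders.

```terraform
# "custom_traces" is a hypothetical resource name.
resource "anthropic_telemetry_destination" "custom_traces" {
  endpoint_url = "https://gateway.example.com"
  workspaces   = { all = {} }

  traces = {
    enabled = true

    # To stop exporting content, set "metadata_only"; removing this line
    # keeps the current value.
    content_mode = "content"

    # Hypothetical path. Same scheme, host, and port as the destination's
    # endpoint_url; the API appends nothing to it.
    endpoint_url = "https://gateway.example.com/ingest/spans"

    # Placeholder. From 1 up to the API's maximum; the error for a value
    # above the maximum states the maximum.
    max_content_bytes = 4096
  }
}
```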


<a id="nestedatt--delivery_health"></a>
### Nested Schema for `delivery_health`

Read-Only:

- `traces` (Attributes) The most recent results of span deliveries to this destination. (see [below for nested schema](#nestedatt--delivery_health--traces))

<a id="nestedatt--delivery_health--traces"></a>
### Nested Schema for `delivery_health.traces`

Read-Only:

- `last_error` (String) A message that describes the most recent failed delivery to the destination, or `null` if no delivery has failed yet.

Examples are `temporary DNS failure`, `TLS failure`, `timeout`, `connection failure`, `invalid address`, `HTTP error (status 503)`, and `redirect (status 301)`. The message is `invalid address` both for a hostname that doesn't exist and for an address that isn't publicly routable. It never contains the endpoint's response body, a header value, a network address, or TLS details.

`last_error` and `last_error_at` always change together. A later successful delivery doesn't clear them. If `last_success_at` is later than `last_error_at`, a delivery has succeeded since this failure.

See the [OpenTelemetry export guide](https://platform.claude.com/docs/en/manage-claude/opentelemetry/api#delivery-errors) to learn the likely cause of each error.
- `last_error_at` (String) Time of the failure that `last_error` describes, or `null` if no delivery has failed yet. Changes together with `last_error`.
- `last_success_at` (String) Time of the most recent successful delivery to the destination, or `null` if no delivery has succeeded yet.
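
Because a later success doesn't clear `last_error`, the two timestamps have to be compared to tell whether a failure is still the latest result. This sketch uses Terraform's `timecmp` function and assumes that both timestamps are RFC 3339 strings and that `delivery_health.traces` is non-null; the names `health_example`, `traces_health`, and `failing_now` are placeholders.

```terraform
# "health_example" is a hypothetical resource name.
resource "anthropic_telemetry_destination" "health_example" {
  endpoint_url = "https://gateway.example.com"
  workspaces   = { all = {} }
}

locals {
  # Hypothetical local. Assumption: delivery_health.traces is non-null.
  traces_health = anthropic_telemetry_destination.health_example.delivery_health.traces
}

# Hypothetical output: true when no delivery has succeeded since the last failure.
output "failing_now" {
  value = (
    local.traces_health.last_error_at == null ? false : (
      local.traces_health.last_success_at == null ? true :
      # Assumption: RFC 3339 timestamps. timecmp returns 1 when the first is later.
      timecmp(local.traces_health.last_success_at, local.traces_health.last_error_at) <= 0
    )
  )
}
```

The output reflects the values from Terraform's last read of the destination, not live delivery status.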



<a id="nestedatt--state"></a>
### Nested Schema for `state`

Read-Only:

- `disabled` (Attributes) (see [below for nested schema](#nestedatt--state--disabled))
- `enabled` (Attributes) (see [below for nested schema](#nestedatt--state--enabled))

<a id="nestedatt--state--disabled"></a>
### Nested Schema for `state.disabled`

Read-Only:

- `reason` (Attributes) Whether a caller or the API disabled the destination and, when the API did, why. (see [below for nested schema](#nestedatt--state--disabled--reason))

<a id="nestedatt--state--disabled--reason"></a>
### Nested Schema for `state.disabled.reason`

Read-Only:

- `caller` (Attributes) (see [below for nested schema](#nestedatt--state--disabled--reason--caller))
- `invalid_address` (Attributes) (see [below for nested schema](#nestedatt--state--disabled--reason--invalid_address))
- `redirect` (Attributes) (see [below for nested schema](#nestedatt--state--disabled--reason--redirect))
- `sustained_failure` (Attributes) (see [below for nested schema](#nestedatt--state--disabled--reason--sustained_failure))
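
The reasons carry no attributes of their own, so one way to read the reason is to find which one is set. This sketch assumes that `state.disabled` is null while the destination is enabled and that at most one reason is non-null; the names `reason_example`, `disabled`, and `disabled_reason` are placeholders.

```terraform
# "reason_example" is a hypothetical resource name.
resource "anthropic_telemetry_destination" "reason_example" {
  endpoint_url = "https://gateway.example.com"
  workspaces   = { all = {} }
}

locals {
  # Hypothetical local. Assumption: null while the destination is enabled.
  disabled = anthropic_telemetry_destination.reason_example.state.disabled
}

# Hypothetical output: the name of the reason that is set, or null.
output "disabled_reason" {
  # Assumption: at most one reason is non-null; one() fails on more than one.
  value = local.disabled == null ? null : one([
    for name, value in local.disabled.reason : name if value != null
  ])
}
```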

<a id="nestedatt--state--disabled--reason--caller"></a>
### Nested Schema for `state.disabled.reason.caller`


<a id="nestedatt--state--disabled--reason--invalid_address"></a>
### Nested Schema for `state.disabled.reason.invalid_address`


<a id="nestedatt--state--disabled--reason--redirect"></a>
### Nested Schema for `state.disabled.reason.redirect`


<a id="nestedatt--state--disabled--reason--sustained_failure"></a>
### Nested Schema for `state.disabled.reason.sustained_failure`




<a id="nestedatt--state--enabled"></a>
### Nested Schema for `state.enabled`

## Import

Import is supported using the following syntax:

The [`terraform import` command](https://developer.hashicorp.com/terraform/cli/commands/import) can be used, for example:

```shell
terraform import anthropic_telemetry_destination.example_telemetry_destination '<destination_id>'
```
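
In Terraform 1.5 and later, an `import` block is likely an alternative to the command. This sketch assumes the block accepts the same destination ID and that the resource arguments match the existing destination.

```terraform
import {
  to = anthropic_telemetry_destination.example_telemetry_destination
  # Assumption: the same ID that the terraform import command takes.
  id = "<destination_id>"
}

# Assumption: these arguments match the existing destination.
resource "anthropic_telemetry_destination" "example_telemetry_destination" {
  endpoint_url = "https://gateway.example.com"
  workspaces   = { all = {} }
}
```

The API never returns header values, so an import cannot recover them; only `header_names` is read back.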
