---
# generated by https://github.com/hashicorp/terraform-plugin-docs
page_title: "anthropic_workspace Resource - Anthropic"
subcategory: ""
description: |-
  
---

# anthropic_workspace (Resource)



## Example Usage

```terraform
resource "anthropic_workspace" "example_workspace" {
  name          = "Workspace Name"
  display_color = "#6C5BB9"
  tags = {
    env  = "prod"
    team = "platform"
  }
}
```

<!-- schema generated by tfplugindocs -->
## Schema

### Required

- `name` (String) Name of the Workspace.

### Optional

- `data_residency` (Attributes) Data residency configuration for the workspace. If omitted at creation, defaults to `workspace_geo = "us"`, `allowed_inference_geos = ["unrestricted"]`, and `default_inference_geo = "global"`.
Removing it from the configuration keeps the current value. (see [below for nested schema](#nestedatt--data_residency))
- `deletion_protection` (Boolean) Whether Terraform refuses to destroy or replace the workspace. Destroying or replacing a workspace archives it. Defaults to `true`. To destroy or replace the workspace, set this to `false` and apply that change first.
- `display_color` (String) Hex color code representing the Workspace in the Anthropic Console.
- `external_key_id` (String) ID of the customer-managed encryption key (CMEK) configuration to use for this Workspace. Setting this field requires CMEK to be enabled for your organization. When set, data stored for this Workspace is encrypted with the referenced key. Create key configurations with the External Keys API.

  On Claude Platform on AWS, the value for an AWS KMS key is the key's ARN, and your organization's own key must be a single-Region key in the same Region as the Workspace. If that key is outside the Workspace's AWS account, it can be attached only by updating an active Workspace. On that platform the key is validated against this Workspace when it is attached, so a key-policy problem is reported as an error on the request that attaches it.

  This field is write-once: after a key is attached to a Workspace, it cannot be detached or replaced, and a plan that changes the value fails. To rotate key material, rotate the underlying key in your cloud KMS; the `external_key_id` stays the same.

  To use a different value, create a new workspace as another `anthropic_workspace` resource and move over to it. A value that is not known until apply, such as the `id` of a resource that the same plan creates, passes the plan. If it turns out to differ from the current value, the apply fails and the workspace stays as it is.

  A workspace and its key must have the same user profile, or both must have none.
- `tags` (Map of String) User-defined tags as string key-value pairs. Keys may not begin with `anthropic`.
- `user_profile_id` (String) ID of a user profile to attach to the Workspace. Every inference request through the Workspace must then name this user profile; the API rejects a request that names no profile or a different one. The user profile cannot be replaced or removed later, and it cannot be deleted until every Workspace that has it is archived.

  To use a different value, create a new workspace as another `anthropic_workspace` resource and move over to it. A value that is not known until apply, such as the `id` of a resource that the same plan creates, passes the plan. If it turns out to differ from the current value, the apply fails and the workspace stays as it is.

  A workspace and its key must have the same user profile, or both must have none. This value cannot be changed once it is set: a plan that changes it fails.
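
Because `external_key_id` and `user_profile_id` are write-once, changing either one means moving to a new workspace. The following is a minimal sketch of one way to do that. The variable names, resource labels, and workspace names are hypothetical, and it assumes the new key configuration and user profile already exist.

```terraform
# Hypothetical inputs: IDs of objects assumed to exist already.
variable "new_external_key_id" {
  type        = string
  description = "CMEK configuration ID (the key ARN for an AWS KMS key on Claude Platform on AWS)."
}

variable "new_user_profile_id" {
  type        = string
  description = "Must match the key's user profile, or stay null if the key has none."
  default     = null
}

# The replacement workspace, created with the new write-once values.
resource "anthropic_workspace" "new" {
  name            = "Platform v2" # hypothetical name
  external_key_id = var.new_external_key_id
  user_profile_id = var.new_user_profile_id
}

# The workspace being retired. Keep its other arguments as they are and
# only turn off deletion protection.
resource "anthropic_workspace" "old" {
  name                = "Platform" # hypothetical name
  deletion_protection = false
}
```

Apply this configuration first so that `deletion_protection = false` takes effect. Once nothing depends on the old workspace, remove its block and apply again to archive it.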

### Read-Only

- `archived_at` (String) RFC 3339 datetime string indicating when the Workspace was archived, or `null` if the Workspace is not archived.
- `compartment_id` (String) Identifier for this Workspace's encryption compartment. When you configure an AWS KMS customer-managed encryption key (CMEK) that isn't bound to a user profile, reference this value in your KMS key-policy condition so the key is scoped to this compartment. On GCP and Azure, Anthropic enforces the compartment binding automatically; you do not need to reference this value in your key configuration.

  See the CMEK integration guide for the required key configuration. Unless your organization is on Claude Platform on AWS, that configuration includes a separate value used during key validation. On Claude Platform on AWS there is no separate validation value: your organization's own key is validated against this Workspace's `compartment_id` when it is attached. If the key policy uses the compartment condition, add this value to the policy before attaching the key.
- `created_at` (String) RFC 3339 datetime string indicating when the Workspace was created.
- `id` (String) ID of the Workspace.
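
As a rough sketch, `compartment_id` can be fed into an AWS KMS key-policy statement as follows. The principal, actions, condition operator, and condition key are not listed on this page, so they appear as hypothetical variables to fill in from the CMEK integration guide.

```terraform
# Hypothetical inputs: take the real values from the CMEK integration guide.
variable "cmek_principal_type" {
  type = string
}

variable "cmek_principal" {
  type = string
}

variable "cmek_actions" {
  type = list(string)
}

variable "cmek_condition_operator" {
  type = string
}

variable "cmek_condition_key" {
  type = string
}

# Created without external_key_id so that compartment_id is known first.
resource "anthropic_workspace" "encrypted" {
  name = "Encrypted Workspace" # hypothetical name
}

# One policy statement, rendered as JSON, scoped to this compartment.
output "kms_policy_statement" {
  value = jsonencode({
    Effect    = "Allow"
    Principal = { (var.cmek_principal_type) = var.cmek_principal }
    Action    = var.cmek_actions
    Resource  = "*"
    Condition = {
      # The parentheses make the map key an expression.
      (var.cmek_condition_operator) = {
        (var.cmek_condition_key) = anthropic_workspace.encrypted.compartment_id
      }
    }
  })
}
```

The compartment ID exists only after the workspace does, so this sketch suggests two steps: create the workspace and add the statement to the key policy, then set `external_key_id` in a later apply.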

<a id="nestedatt--data_residency"></a>
### Nested Schema for `data_residency`

Optional:

- `allowed_inference_geos` (List of String) Permitted inference geo values. Set a list of specific geos, or `["unrestricted"]` to allow all geos. Defaults to `["unrestricted"]` if omitted.
The one-element list `["unrestricted"]` corresponds to the API value `"unrestricted"`.
Removing it from the configuration keeps the current value.
- `default_inference_geo` (String) Default inference geo applied when requests omit the parameter. Defaults to `"global"` if omitted. Must be a member of `allowed_inference_geos` unless `allowed_inference_geos` is `["unrestricted"]`.
Available values: `"global"`, `"us"`.
Removing it from the configuration keeps the current value.
- `workspace_geo` (String) Geographic region for workspace data storage. Immutable after creation. Defaults to `"us"` if omitted.
Available values: `"us"`.
This value can only be set when the resource is created: a plan that changes it fails.
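
A minimal sketch of two `data_residency` configurations, one restricted and one that spells out the defaults. The resource labels and workspace names are hypothetical, and it assumes `"us"` is accepted in `allowed_inference_geos` as it is for `default_inference_geo`.

```terraform
# Restricts inference to the US geo (hypothetical workspace).
resource "anthropic_workspace" "us_only" {
  name = "US Only"

  # A nested attribute, so it is assigned with "=".
  data_residency = {
    workspace_geo          = "us"
    allowed_inference_geos = ["us"] # assumed valid list member
    default_inference_geo  = "us"   # must be in allowed_inference_geos
  }
}

# States the documented defaults explicitly (hypothetical workspace).
resource "anthropic_workspace" "unrestricted" {
  name = "Unrestricted"

  data_residency = {
    workspace_geo          = "us"
    allowed_inference_geos = ["unrestricted"] # a one-element list, not a string
    default_inference_geo  = "global"
  }
}
```

The first workspace sets `default_inference_geo` explicitly because the default, `"global"`, is not a member of `["us"]`.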

## Import

Import is supported using the following syntax:

The [`terraform import` command](https://developer.hashicorp.com/terraform/cli/commands/import) can be used, for example:

```shell
terraform import anthropic_workspace.example_workspace '<workspace_id>'
```
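
In Terraform v1.5.0 and later, the same import can be expressed in configuration with an `import` block. A minimal sketch, assuming `<workspace_id>` is replaced with the real ID and `name` matches the existing workspace:

```terraform
import {
  to = anthropic_workspace.example_workspace
  id = "<workspace_id>" # placeholder for the real Workspace ID
}

resource "anthropic_workspace" "example_workspace" {
  # Assumed to match the existing workspace, so the plan does not rename it.
  name = "Workspace Name"
}
```

With this form, `terraform plan` previews the import before `terraform apply` records it in state.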
