---
# generated by https://github.com/hashicorp/terraform-plugin-docs
page_title: "anthropic_workspace_member Resource - Anthropic"
subcategory: ""
description: |-
  Manages a User's membership and role in a Workspace.
---

# anthropic_workspace_member (Resource)

Manages a User's membership and role in a Workspace.

## Example Usage

```terraform
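# Grants a User the admin role in a Workspace.
resource "anthropic_workspace_member" "example_workspace_member" {
  # Requires an anthropic_workspace resource named "example_workspace" in the same configuration.
  workspace_id = anthropic_workspace.example_workspace.id

  # Replace with the ID of the User to add.
  user_id        = "user_01WxYzAbCdEfGhJkMnPqRsTu"
  workspace_role = "workspace_admin"
}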
```
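
To manage several members of one Workspace, the resource can be combined with Terraform's `for_each` meta-argument. The following is a minimal sketch, assuming the provider is already configured elsewhere in the configuration. The variables `workspace_id` and `workspace_members` and the resource name `members` are hypothetical names chosen for illustration.

```terraform
# Assumption: the anthropic provider is configured elsewhere.

# Hypothetical input: ID of an existing Workspace.
variable "workspace_id" {
  type = string
}

# Hypothetical input: map of User ID to workspace role.
variable "workspace_members" {
  type = map(string)
}

# Hypothetical resource name; creates one instance per map entry,
# addressed by User ID.
resource "anthropic_workspace_member" "members" {
  for_each = var.workspace_members

  workspace_id   = var.workspace_id
  user_id        = each.key
  workspace_role = each.value
}
```

Keying instances by User ID, rather than using `count` over a list, keeps each instance's address stable. With `count`, removing an entry from the middle of the list would shift `user_id` on the later instances and force them to be replaced.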

<!-- schema generated by tfplugindocs -->
## Schema

### Required

- `user_id` (String) ID of the User.
Cannot be updated in place: changing it replaces (destroys and re-creates) the resource.
- `workspace_id` (String) ID of the Workspace.
Cannot be updated in place: changing it replaces (destroys and re-creates) the resource.
- `workspace_role` (String) Role assigned to the Workspace Member. Cannot be `workspace_billing`.
Available values: `workspace_admin`, `workspace_developer`, `workspace_restricted_developer`, `workspace_user`.
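
These constraints can also be enforced in the configuration itself. The sketch below, assuming the provider is already configured, uses a variable `validation` block to accept only the roles listed above and `prevent_destroy` to block the replacement triggered by changing `user_id` or `workspace_id`. The variables `workspace_id`, `user_id`, and `member_role` and the resource name `guarded` are hypothetical.

```terraform
# Assumption: the anthropic provider is configured elsewhere.

# Hypothetical input: ID of an existing Workspace.
variable "workspace_id" {
  type = string
}

# Hypothetical input: ID of the User to add.
variable "user_id" {
  type = string
}

# Hypothetical input: role to assign, restricted to the documented values.
variable "member_role" {
  type = string

  validation {
    # workspace_billing is not in this list, so it is rejected.
    condition = contains([
      "workspace_admin",
      "workspace_developer",
      "workspace_restricted_developer",
      "workspace_user",
    ], var.member_role)
    error_message = "The member_role value must be one of the documented workspace roles."
  }
}

# Hypothetical resource name.
resource "anthropic_workspace_member" "guarded" {
  workspace_id   = var.workspace_id
  user_id        = var.user_id
  workspace_role = var.member_role

  lifecycle {
    # Fails any plan that would destroy this resource, including a replacement.
    prevent_destroy = true
  }
}
```

`prevent_destroy` only applies while the resource block remains in the configuration; deleting the block removes the protection along with it.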

### Read-Only

- `id` (String) ID of the User.
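
Because `id` holds only the User ID, it does not say which Workspace the membership belongs to. A minimal sketch, assuming the `example_workspace_member` resource from Example Usage, is to expose `id` directly and also combine it with `workspace_id`. The output names `member_user_id` and `member_key` are hypothetical.

```terraform
# Assumption: example_workspace_member is defined as in Example Usage.

# Hypothetical output: the read-only id, which is the User ID.
output "member_user_id" {
  value = anthropic_workspace_member.example_workspace_member.id
}

# Hypothetical output: Workspace ID and User ID joined with a slash.
output "member_key" {
  value = join("/", [
    anthropic_workspace_member.example_workspace_member.workspace_id,
    anthropic_workspace_member.example_workspace_member.id,
  ])
}
```

The combined value has the same `<workspace_id>/<user_id>` shape used for import.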

## Import

Import an existing Workspace Member with the [`terraform import` command](https://developer.hashicorp.com/terraform/cli/commands/import), using an ID of the form `<workspace_id>/<user_id>`. For example:

```shell
terraform import anthropic_workspace_member.example_workspace_member '<workspace_id>/<user_id>'
```
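
Terraform 1.5 and later also support declarative `import` blocks. The following is a sketch, assuming this resource accepts the same `<workspace_id>/<user_id>` ID in an `import` block as on the command line and that the `example_workspace_member` resource block already exists in the configuration.

```terraform
# Assumption: the ID format matches the terraform import command above.
import {
  # Address of the resource block that will manage the imported member.
  to = anthropic_workspace_member.example_workspace_member

  # Replace both placeholders with real IDs before running terraform plan.
  id = "<workspace_id>/<user_id>"
}
```

With this form, `terraform plan` previews the import and `terraform apply` performs it, so any mismatch between the configuration and the existing member shows up for review first.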
