---
# generated by https://github.com/hashicorp/terraform-plugin-docs
page_title: "anthropic_workspace_service_account Resource - Anthropic"
subcategory: ""
description: |-
  
---

# anthropic_workspace_service_account (Resource)



## Example Usage

```terraform
resource "anthropic_workspace_service_account" "example_workspace_service_account" {
  # Refers to an anthropic_workspace resource declared elsewhere in the configuration.
  workspace_id       = anthropic_workspace.example_workspace.id
  service_account_id = "svac_01SDCCSbTxrXDpWc1phhtcfK"
  workspace_role     = "workspace_admin"
}
```

<!-- schema generated by tfplugindocs -->
## Schema

### Required

- `service_account_id` (String) Tagged ID (`svac_...`) of the service account to add to the workspace.
Cannot be updated in place: changing it replaces (destroys and re-creates) the resource.
- `workspace_id` (String) ID of the workspace.
Cannot be updated in place: changing it replaces (destroys and re-creates) the resource.
- `workspace_role` (String) Role to assign to the service account in this workspace.
Available values: "workspace_admin", "workspace_developer", "workspace_restricted_developer", "workspace_user".
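
When several service accounts need access to the same workspace, the required arguments can be driven from a map. The following is a minimal sketch, not a prescribed layout: the variable names `workspace_id` and `service_account_roles` and the resource name `members` are hypothetical, and the validation simply repeats the available `workspace_role` values so that a typo fails before any API call.

```terraform
# Hypothetical input: the workspace that receives the memberships.
variable "workspace_id" {
  type = string
}

# Hypothetical input: service account ID (svac_...) => role in the workspace.
variable "service_account_roles" {
  type = map(string)

  validation {
    # Accept only the documented workspace_role values.
    condition = alltrue([
      for role in values(var.service_account_roles) : contains([
        "workspace_admin",
        "workspace_developer",
        "workspace_restricted_developer",
        "workspace_user",
      ], role)
    ])
    error_message = "Each role must be one of the available workspace_role values."
  }
}

# One membership per map entry, addressed by service account ID.
resource "anthropic_workspace_service_account" "members" {
  for_each = var.service_account_roles

  workspace_id       = var.workspace_id
  service_account_id = each.key
  workspace_role     = each.value
}
```

Keying `for_each` by service account ID keeps each instance address stable, so adding or removing one entry leaves the other memberships untouched. Changing `workspace_id` still replaces every instance.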

### Read-Only

- `created_by_actor_id` (String) Tagged ID (`user_...`/`svac_...`) of the actor who created this membership.
- `id` (String) Tagged ID of the service account in this membership.
- `implicit` (Boolean) True when this is the implicit default-workspace membership every service account has when no explicit membership exists. Implicit memberships have role `workspace_user` and cannot be removed.
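
The read-only attributes can be referenced like any other resource attribute, for example to record who granted access. This sketch assumes it sits alongside the `example_workspace_service_account` resource from Example Usage; the output names are hypothetical.

```terraform
# Hypothetical output: tagged ID of the actor who created the membership.
output "membership_created_by" {
  value = anthropic_workspace_service_account.example_workspace_service_account.created_by_actor_id
}

# Hypothetical output: true only for the implicit default-workspace membership.
output "membership_is_implicit" {
  value = anthropic_workspace_service_account.example_workspace_service_account.implicit
}
```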

## Import

Import is supported using an ID of the form `<workspace_id>/<service_account_id>`.

The [`terraform import` command](https://developer.hashicorp.com/terraform/cli/commands/import) can be used, for example:

```shell
terraform import anthropic_workspace_service_account.example_workspace_service_account '<workspace_id>/<service_account_id>'
```
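
In Terraform v1.5.0 and later, the same import can also be declared in configuration with an `import` block, which lets it be reviewed in a plan first. This is a minimal sketch, assuming the block accepts the same composite ID as the command and that the resource is declared as in Example Usage; replace the placeholders with real IDs.

```terraform
import {
  # The resource block that will manage the existing membership.
  to = anthropic_workspace_service_account.example_workspace_service_account

  # Assumption: same composite ID format as the terraform import command.
  id = "<workspace_id>/<service_account_id>"
}
```

The `workspace_id` and `service_account_id` arguments in the resource block should match the imported membership; otherwise the plan would replace it, since neither can be updated in place.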
